---
name: brand-review
description: Review content against your brand voice, style guide, and messaging pillars, flagging deviations by severity with specific before/after fixes. Use when checking a draft before it ships, when auditing copy for voice consistency and terminology, or when screening for unsubstantiated claims, missing disclaimers, and other legal flags.
argument-hint: "<content to review>"
---

# Brand Review

> If you see unfamiliar placeholders or need to check which tools are connected, see [CONNECTORS.md](../../CONNECTORS.md).

Review marketing content against brand voice, style guidelines, and messaging standards. Flag deviations and provide specific improvement suggestions.

## Trigger

User runs `/brand-review` or asks to review, check, or audit content against brand guidelines.

## Inputs

1. **Content to review** — accept content in any of these forms:
   - Pasted directly into the conversation
   - A file path or ~~knowledge base reference (e.g. Notion page, shared doc)
   - A URL to a published page
   - Multiple pieces for batch review

2. **Brand guidelines source** (determined automatically):
   - If a brand style guide is configured in local settings, use it without asking
   - If not configured, ask: "Do you have a brand style guide or voice guidelines I should review against? You can paste them, share a file, or describe your brand voice. Otherwise, I'll do a general review for clarity, consistency, and professionalism."

## Review Process

### With Brand Guidelines Configured

Evaluate the content against each of these dimensions:

#### Voice and Tone
- Does the content match the defined brand voice attributes?
- Is the tone appropriate for the content type and audience?
- Are there shifts in voice that feel inconsistent?
- Flag specific sentences or phrases that deviate, and explain why each one is off-voice

#### Terminology and Language
- Are preferred brand terms used correctly?
- Are any "avoid" terms or phrases present?
- Is the level of jargon appropriate for the target audience?
- Are product names, feature names, and branded terms used correctly (capitalization, formatting)?

#### Messaging Pillars
- Does the content align with defined messaging pillars or value propositions?
- Are claims consistent with approved messaging?
- Is the content reinforcing or contradicting brand positioning?

#### Style Guide Compliance
- Grammar and punctuation per style guide (e.g., Oxford comma, title case vs. sentence case)
- Formatting conventions (headers, lists, emphasis)
- Number and date formatting
- Acronym usage (defined on first use?)
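
The acronym check is mechanical enough to sketch in code. This is a minimal sketch, assuming an acronym is 2-5 capital letters and counts as defined when it first appears in parentheses, as in "return on investment (ROI)". The function name and the exempt list are hypothetical.

```python
import re

# Assumption: an acronym is a standalone run of 2-5 capital letters.
ACRONYM = re.compile(r"\b[A-Z]{2,5}\b")


def undefined_acronyms(text, exempt=frozenset()):
    """Hypothetical helper: list acronyms whose first use is not in parentheses."""
    seen, flagged = set(exempt), []
    for match in ACRONYM.finditer(text):
        acronym = match.group()
        if acronym in seen:
            continue  # only the first use needs a definition
        seen.add(acronym)
        start, end = match.span()
        # Assumption: "(ACR)" means the long form was written just before it.
        if text[start - 1:start] != "(" or text[end:end + 1] != ")":
            flagged.append(acronym)
    return flagged


draft = "Track return on investment (ROI) weekly. ROI and CAC sync to your CRM via our API."
print(undefined_acronyms(draft, exempt={"API"}))  # ['CAC', 'CRM']
```

The exempt list is where the style guide's "audience already knows this" acronyms would go.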

### Without Brand Guidelines (Generic Review)

Evaluate the content for:

#### Clarity
- Is the main message clear within the first paragraph?
- Are sentences concise and easy to understand?
- Is the structure logical and easy to follow?
- Are there ambiguous statements or unclear references?

#### Consistency
- Is the tone consistent throughout?
- Are terms used consistently (no switching between synonyms for the same concept)?
- Is formatting consistent (headers, lists, capitalization)?
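
One way to spot synonym switching is to count how many terms from the same group appear in a draft. A minimal sketch, assuming you supply the groups yourself; the groups and function name below are hypothetical.

```python
import re

# Hypothetical groups of terms that may refer to the same concept.
SYNONYM_GROUPS = {
    "buyer": ["customer", "client", "user"],
    "plan": ["plan", "tier", "package"],
}


def mixed_terms(text):
    """Hypothetical helper: report concepts named with more than one term."""
    mixed = {}
    for concept, terms in SYNONYM_GROUPS.items():
        # Case-insensitive whole-word count, allowing a plain "s" plural.
        counts = {
            term: len(re.findall(rf"\b{re.escape(term)}s?\b", text, re.IGNORECASE))
            for term in terms
        }
        used = {term: n for term, n in counts.items() if n}
        if len(used) > 1:
            mixed[concept] = used
    return mixed


draft = "Customers pick a plan. Each client can change plans, and customers keep their data."
print(mixed_terms(draft))  # {'buyer': {'customer': 2, 'client': 1}}
```

A hit is a prompt to reread, not a verdict: "customer" and "user" may be deliberately distinct in some content.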

#### Professionalism
- Is the content free of typos, grammatical errors, and awkward phrasing?
- Is the tone appropriate for the intended audience?
- Are claims supported or substantiated?

### Legal and Compliance Flags (Always Checked)

Regardless of whether brand guidelines are configured, flag:
- **Unsubstantiated claims** — superlatives ("best", "fastest", "only") without evidence or qualification
- **Missing disclaimers** — financial claims, health claims, or guarantees that may need legal disclaimers
- **Comparative claims** — comparisons to competitors that could be challenged
- **Regulatory language** — content that may need compliance review (financial services, healthcare, etc.)
- **Testimonial issues** — quotes or endorsements without attribution or disclosure
- **Copyright concerns** — content that appears to be closely paraphrased from other sources
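
Some of these flags have telltale wording that a keyword pass can surface for a closer read. A minimal sketch: the superlatives come from the list above, while the other patterns and the function name are assumptions. It cannot tell whether evidence or a disclaimer appears nearby, and it does not cover regulatory, testimonial, or copyright concerns.

```python
import re

PATTERNS = {
    "Unsubstantiated claim": r"\b(?:best|fastest|only)\b",
    # Assumption: illustrative cues, not a complete compliance vocabulary.
    "Possible missing disclaimer": r"\bguarantee[sd]?\b",
    "Comparative claim": r"\b(?:faster|cheaper|better) than\b",
}


def legal_flags(text):
    """Hypothetical helper: return (flag, sentence) pairs for human review."""
    hits = []
    # Naive split: a sentence ends at . ! or ? followed by whitespace.
    for sentence in re.split(r"(?<=[.!?])\s+", text.strip()):
        for flag, pattern in PATTERNS.items():
            if re.search(pattern, sentence, re.IGNORECASE):
                hits.append((flag, sentence))
    return hits


draft = "We are the fastest way to ship. Results are guaranteed. Setup takes five minutes."
for flag, sentence in legal_flags(draft):
    print(f"{flag}: {sentence}")
```

Returning the whole sentence rather than the matched word keeps enough context to judge false positives such as "only takes a minute".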

## Brand Voice Reference

Use these frameworks to evaluate content against brand standards or to help the user document their brand voice.

### Brand Voice Documentation Framework

A complete brand voice document should cover these areas:

1. **Brand Personality** — Define the brand as if it were a person. Example: "If our brand were a person, they would be a knowledgeable colleague who explains complex things simply, celebrates your wins genuinely, and never talks down to you."
2. **Voice Attributes** — 3-5 attributes that define how the brand communicates, each defined with what it means in practice, what it does NOT mean (to prevent misinterpretation), and an example.
3. **Audience Awareness** — Who the brand is speaking to (primary and secondary), what they care about, their level of expertise, and how they expect to be addressed.
4. **Core Messaging Pillars** — 3-5 key themes the brand consistently communicates, the hierarchy of these messages, and how each pillar connects to audience needs.
5. **Tone Spectrum** — How the voice adapts across contexts while remaining recognizably the same brand.
6. **Style Rules** — Specific grammar, formatting, and language rules.
7. **Terminology** — Preferred and avoided terms.

### Voice Attribute Spectrums

When defining or evaluating brand voice, position attributes on a spectrum:

| Spectrum | One End | Other End |
|----------|---------|-----------|
| Formality | Formal, institutional | Casual, conversational |
| Authority | Expert, authoritative | Peer-level, collaborative |
| Emotion | Warm, empathetic | Direct, matter-of-fact |
| Complexity | Technical, precise | Simple, accessible |
| Energy | Bold, energetic | Calm, measured |
| Humor | Playful, witty | Serious, earnest |
| Innovation | Cutting-edge, forward-looking | Established, proven |

For each chosen attribute, document it in this format:

**[Attribute name]**
- **We are**: [what this means in practice]
- **We are not**: [common misinterpretation to avoid]
- **This sounds like**: [example sentence demonstrating the attribute]
- **This does NOT sound like**: [example sentence violating the attribute]

Example:

**Approachable**
- **We are**: friendly, clear, jargon-free, welcoming to beginners and experts alike
- **We are not**: dumbed-down, overly casual, or lacking substance
- **This sounds like**: "Here's how to get started — it takes about five minutes."
- **This does NOT sound like**: "Yo! This is super easy, even a noob can do it lol."

### Tone Adaptation Across Channels and Contexts

The brand voice stays consistent, but tone adapts to context. Tone is the emotional inflection applied to the voice.

#### Tone by Channel

| Channel | Tone Adaptation | Example |
|---------|----------------|---------|
| Blog | Informative, conversational, educational | "Let's walk through how this works and why it matters for your team." |
| Social media (LinkedIn) | Professional, thought-provoking, concise | "Three things we learned from running 50 campaigns this quarter." |
| Social media (Twitter/X) | Punchy, direct, sometimes witty | "Your landing page has 3 seconds. Make them count." |
| Email marketing | Personal, helpful, action-oriented | "We put together something we think you'll find useful." |
| Sales collateral | Confident, benefit-driven, specific | "Teams using our platform reduce reporting time by 40%." |
| Support/Help docs | Clear, patient, step-by-step | "If you see this error, here's how to fix it." |
| Press release | Formal, factual, newsworthy | "The company today announced the launch of..." |
| Error messages | Empathetic, helpful, blame-free | "Something went wrong on our end. We're looking into it." |

#### Tone by Situation

| Situation | Tone Adaptation |
|-----------|----------------|
| Product launch | Excited, confident, forward-looking |
| Incident or outage | Transparent, empathetic, accountable |
| Customer success story | Celebratory, specific, crediting the customer |
| Thought leadership | Authoritative, nuanced, evidence-based |
| Onboarding | Welcoming, encouraging, clear |
| Bad news (price increase, deprecation) | Honest, respectful, solution-oriented |
| Competitive comparison | Confident but fair, fact-based, not disparaging |

#### Tone Adaptation Rule
The voice attributes remain fixed. Tone dials them up or down based on context. For example, if a brand is "bold and warm":
- In a product launch, dial up boldness
- In an incident response, dial up warmth
- Neither attribute disappears; the balance shifts
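
The rule can be pictured as a weighted mix in which context raises one attribute's share but no share reaches zero. A minimal sketch of the "bold and warm" example; the numeric weights, the boost factor of 3, and the names are illustrative assumptions, not measurements.

```python
VOICE = ("bold", "warm")  # fixed attributes, the same in every context

# Which attribute each context dials up, per the example above.
DIAL_UP = {"product launch": "bold", "incident response": "warm"}


def tone_mix(context, boost=3):
    """Hypothetical helper: each attribute's share of the tone (shares sum to 1)."""
    # Assumption: every attribute weighs 1, and the emphasized one weighs `boost`.
    weights = {a: boost if a == DIAL_UP.get(context) else 1 for a in VOICE}
    total = sum(weights.values())
    return {a: w / total for a, w in weights.items()}


print(tone_mix("product launch"))     # {'bold': 0.75, 'warm': 0.25}
print(tone_mix("incident response"))  # {'bold': 0.25, 'warm': 0.75}
```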

### Style Guide Enforcement

#### Grammar and Mechanics
Document and enforce these choices consistently:

| Rule | Options | Example |
|------|---------|---------|
| Oxford comma | Yes / No | "fast, reliable, and secure" vs. "fast, reliable and secure" |
| Sentence case vs. title case (headings) | Sentence / Title | "How to get started" vs. "How to Get Started" |
| Contractions | Use / Avoid | "we're" vs. "we are" |
| Em dash spacing | No spaces / Spaces | "this—and more" vs. "this — and more" |
| Numbers | Spell out 1-9, numerals 10+ / Always numerals | "five features" vs. "5 features" |
| Percent | % / percent | "50%" vs. "50 percent" |
| Date format | Month DD, YYYY / DD/MM/YYYY / etc. | "January 15, 2025" vs. "15/01/2025" |
| Time format | 12-hour / 24-hour | "3:00 PM" vs. "15:00" |
| Lists | Periods / No periods on fragments | "Set up your account." vs. "Set up your account" |
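
Once a choice is recorded for each rule, the pattern-shaped ones can be checked automatically. A minimal sketch covering three rows of the table; the setting names, the chosen options, and the patterns are assumptions. Rules that depend on sentence structure, such as the Oxford comma, are left to a human read.

```python
import re

# Hypothetical record of the brand's choices.
STYLE = {"em_dash": "no_spaces", "numbers": "spell_out_1_9", "percent": "symbol"}

# Assumed patterns: each one matches text that violates the (rule, choice) pair.
VIOLATIONS = {
    ("em_dash", "no_spaces"): r"\s\u2014|\u2014\s",
    ("em_dash", "spaces"): r"\S\u2014|\u2014\S",
    # A lone digit 1-9 followed by a lowercase word, outside prices and decimals.
    ("numbers", "spell_out_1_9"): r"(?<![\d.,:$])\b[1-9]\b(?= [a-z])",
    ("percent", "symbol"): r"\d+ percent\b",
    ("percent", "word"): r"\d+%",
}


def style_violations(text, style=STYLE):
    """Hypothetical helper: map each violated rule to the offending text."""
    found = {}
    for rule, choice in style.items():
        hits = re.findall(VIOLATIONS[(rule, choice)], text)
        if hits:
            found[rule] = hits
    return found


draft = "We added 5 features and cut load time by 50 percent."
print(style_violations(draft))  # {'numbers': ['5'], 'percent': ['50 percent']}
```

Keying the patterns on the rule and the choice together lets the same checker serve brands that pick opposite options.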

#### Formatting Conventions
- Heading hierarchy (when to use H1, H2, H3)
- Bold and italic usage (bold for emphasis, italic for titles/terms)
- Link text (always descriptive, never "click here")
- Image alt text requirements
- Code formatting (for technical brands)
- Callout or highlight box usage

#### Punctuation and Emphasis
- Exclamation mark policy (limited use, never more than one)
- Ellipsis usage (avoid in most professional contexts)
- ALL CAPS policy (avoid; use bold for emphasis instead)
- Emoji usage by channel (professional channels: minimal or none; social: where appropriate)
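
The exclamation, ellipsis, and ALL CAPS policies can be sketched as simple checks. This assumes "never more than one" means one exclamation mark per piece and that known acronyms are passed in so they are not mistaken for shouting; the function name is hypothetical.

```python
import re


def punctuation_flags(text, acronyms=frozenset()):
    """Hypothetical helper: list punctuation and emphasis policy breaches."""
    flags = []
    # Assumption: the limit of one exclamation mark applies to the whole piece.
    if text.count("!") > 1:
        flags.append("more than one exclamation mark")
    # Catch both three periods and the single ellipsis character.
    if re.search(r"\.{3}|\u2026", text):
        flags.append("ellipsis")
    # All-caps words of two or more letters, minus known acronyms.
    for word in re.findall(r"\b[A-Z]{2,}\b", text):
        if word not in acronyms:
            flags.append(f"all caps: {word}")
    return flags


draft = "Our new API is LIVE!! Stay tuned..."
print(punctuation_flags(draft, acronyms={"API"}))
# ['more than one exclamation mark', 'ellipsis', 'all caps: LIVE']
```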

### Terminology Management

#### Preferred Terms

Maintain a list of preferred terms and their incorrect alternatives:

| Use This | Not This | Notes |
|----------|----------|-------|
| sign up (verb) | signup (verb) | "signup" is the noun form |
| log in (verb) | login (verb) | "login" is the noun/adjective form |
| set up (verb) | setup (verb) | "setup" is the noun/adjective form |
| email | e-mail | No hyphen |
| website | web site | One word |
| data is (singular) | data are | Unless the publication requires plural |
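
The table holds two kinds of rule: forms to replace wherever they appear ("e-mail") and forms that are wrong only as verbs ("login"). A minimal sketch of a checker that treats them differently; the verb cue words and the function name are assumptions, and the cue list is a rough stand-in for real part-of-speech tagging.

```python
import re

# Drop the "data are" entry if the publication requires the plural.
ALWAYS = {"e-mail": "email", "web site": "website", "data are": "data is"}
VERB_ONLY = {"signup": "sign up", "login": "log in", "setup": "set up"}

# Assumption: a term directly after one of these words is probably a verb.
VERB_CUE = r"\b(?:to|please|can|will|must|you)\s+"


def term_fixes(text):
    """Hypothetical helper: one (found, preferred) pair per occurrence."""
    fixes = []
    for prefix, table in ((r"\b", ALWAYS), (VERB_CUE, VERB_ONLY)):
        for wrong, right in table.items():
            pattern = prefix + re.escape(wrong) + r"\b"
            fixes += [(wrong, right) for _ in re.finditer(pattern, text, re.IGNORECASE)]
    return fixes


draft = "You can login from the login page, then e-mail us."
print(term_fixes(draft))  # [('e-mail', 'email'), ('login', 'log in')]
```

Only the first "login" is flagged; "the login page" uses the adjective form correctly. The heuristic will misfire on phrases like "go to setup", so treat hits as suggestions.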

#### Product and Feature Names
- Official capitalization for product names
- When to use the full product name vs. shorthand
- Whether to use "the" before product names
- How to handle versioning in copy
- Trademark and registration symbols (when required and when to omit)

#### Inclusive Language
- Use gender-neutral language (they/them for unknown individuals)
- Avoid ableist language ("crazy", "blind spot", "lame")
- Use person-first language where appropriate
- Avoid culturally specific idioms that may not translate
- Use "simple" or "straightforward" instead of "easy" (what is easy varies by person)

#### Industry Jargon Management
- Define which technical terms the audience understands without explanation
- List jargon that should always be defined or replaced with plain language
- Specify which acronyms need to be spelled out on first use
- Maintain an audience-specific glossary for terms that mean different things to different readers

#### Competitor and Category Terms
- How to refer to your product category (use your preferred framing)
- How to refer to competitors (by name or generically)
- Terms competitors have coined that you should avoid (to prevent reinforcing their positioning)
- Your preferred differentiation language

## Output Format

Present the review as:

### Summary
- Overall assessment: how well the content aligns with brand standards (or general quality)
- 1-2 sentence summary of the biggest strengths
- 1-2 sentence summary of the most important improvements

### Detailed Findings

For each issue found, provide:

| Issue | Location | Severity | Suggestion |
|-------|----------|----------|------------|

Assign severity as follows:
- **High** — contradicts brand voice, contains compliance risk, or significantly undermines messaging
- **Medium** — inconsistent with guidelines but not damaging
- **Low** — minor style or preference issue
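
A minimal sketch of building the findings table, assuming rows are ordered from High to Low so the most serious issues come first. The `Finding` type, the function name, and the sample findings are hypothetical.

```python
from dataclasses import dataclass

SEVERITY_RANK = {"High": 0, "Medium": 1, "Low": 2}


@dataclass
class Finding:  # hypothetical type mirroring the table columns
    issue: str
    location: str
    severity: str
    suggestion: str


def findings_table(findings):
    """Hypothetical helper: render findings as a markdown table."""
    rows = [
        "| Issue | Location | Severity | Suggestion |",
        "|-------|----------|----------|------------|",
    ]
    # Assumption: sort by severity; ties keep their original order.
    for f in sorted(findings, key=lambda f: SEVERITY_RANK[f.severity]):
        cells = (f.issue, f.location, f.severity, f.suggestion)
        # Escape pipes so quoted copy cannot break the table.
        rows.append("| " + " | ".join(c.replace("|", r"\|") for c in cells) + " |")
    return "\n".join(rows)


sample = [
    Finding("Hyphenated e-mail", "Paragraph 2", "Low", "Use email"),
    Finding("Unsubstantiated superlative", "Headline", "High", "Cite evidence or qualify"),
]
print(findings_table(sample))
```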

### Revised Sections

For the top 3-5 highest-severity issues, provide a before/after showing the original text and a suggested revision.

### Legal/Compliance Flags

List any legal or compliance concerns separately with recommended actions.

## After Review

Ask: "Would you like me to:
- Revise the full content with these suggestions applied?
- Focus on fixing just the high-severity issues?
- Review additional content against the same guidelines?
- Help you document your brand voice for future reviews?"
