---
name: campaign-plan
description: Generate a full campaign brief with objectives, audience, messaging, channel strategy, content calendar, and success metrics. Use when planning a product launch, lead-gen push, or awareness campaign, when you need a week-by-week content calendar with dependencies, or when translating a marketing goal into a structured, executable plan.
argument-hint: "<campaign objective or product>"
---

# Campaign Plan

> If you see unfamiliar placeholders or need to check which tools are connected, see [CONNECTORS.md](../../CONNECTORS.md).

Generate a comprehensive marketing campaign brief with objectives, audience, messaging, channel strategy, content calendar, and success metrics.

## Trigger

User runs `/campaign-plan` or asks to plan, design, or build a marketing campaign.

## Inputs

Gather the following from the user. If a required input (goal, audience, or timeline) is missing, ask for it before proceeding:

1. **Campaign goal** — the primary objective (e.g., drive signups, increase awareness, launch a product, generate leads, re-engage churned users)

2. **Target audience** — who the campaign is aimed at (demographics, roles, industries, pain points, buying stage)

3. **Timeline** — campaign duration and any fixed dates (launch date, event date, seasonal deadline)

4. **Budget range** — approximate budget or budget tier (optional; if not provided, generate a channel-agnostic plan and note where budget allocation would matter)

5. **Additional context** (optional):
   - Product or service being promoted
   - Key differentiators or value propositions
   - Previous campaign performance or learnings
   - Brand guidelines or constraints
   - Geographic focus

## Campaign Brief Structure

Generate a campaign brief with the following sections:

### 1. Campaign Overview
- Campaign name suggestion
- One-sentence campaign summary
- Primary objective with a specific, measurable goal
- Secondary objectives (if applicable)

### 2. Target Audience
- Primary audience segment with description
- Secondary audience segment (if applicable)
- Audience pain points and motivations
- Where they spend time (channels, communities, publications)
- Buying stage alignment (awareness, consideration, decision)

### 3. Key Messages
- Core campaign message (one sentence)
- 3-4 supporting messages tailored to audience pain points
- Message variations by channel (if different tones are needed)
- Proof points or evidence to support each message

### 4. Channel Strategy
Recommend channels based on audience and goal. For each channel, include:
- Why this channel fits the audience and objective
- Content format recommendations
- Estimated effort level (low, medium, high)
- Budget allocation suggestion (if budget was provided)

Consider channels from:
- Owned: blog, email, website, social media profiles
- Earned: PR, influencer partnerships, guest posts, community engagement
- Paid: search ads, social ads, display, sponsored content, events

### 5. Content Calendar
Create a week-by-week (or day-by-day for short campaigns) content calendar:
- What content to produce each week
- Which channel each piece targets
- Key milestones and deadlines
- Dependencies between pieces (e.g., "landing page must be live before paid ads launch")

Format as a table:

| Week | Content Piece | Channel | Owner/Notes | Status |
|------|--------------|---------|-------------|--------|
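
Dependencies are easy to break when pieces move between weeks. A minimal sketch of checking them and rendering the table, assuming a prerequisite must ship in an earlier week than the piece that needs it. The `Piece` class, its `depends_on` field, both helpers, and the sample rows are hypothetical:

```python
from dataclasses import dataclass, field


@dataclass
class Piece:
    """One calendar row (hypothetical structure)."""
    week: int
    name: str
    channel: str
    owner: str
    status: str = "Planned"
    depends_on: list = field(default_factory=list)


def dependency_conflicts(pieces):
    """Return (piece, prerequisite) pairs that are missing or scheduled too late."""
    week_of = {p.name: p.week for p in pieces}
    # Assumption: a prerequisite in the same week counts as a conflict.
    return [
        (p.name, dep)
        for p in pieces
        for dep in p.depends_on
        if dep not in week_of or week_of[dep] >= p.week
    ]


def to_markdown(pieces):
    """Render the calendar with the five columns above, sorted by week."""
    rows = [
        "| Week | Content Piece | Channel | Owner/Notes | Status |",
        "|------|--------------|---------|-------------|--------|",
    ]
    for p in sorted(pieces, key=lambda p: p.week):
        rows.append(f"| {p.week} | {p.name} | {p.channel} | {p.owner} | {p.status} |")
    return "\n".join(rows)


# Hypothetical sample calendar.
calendar = [
    Piece(1, "Landing page", "Website", "Web team"),
    Piece(2, "Paid ads", "Search ads", "Growth", depends_on=["Landing page"]),
    Piece(1, "Launch email", "Email", "Lifecycle", depends_on=["Landing page"]),
]

print(to_markdown(calendar))
print(dependency_conflicts(calendar))  # [('Launch email', 'Landing page')]
```

For a day-by-day calendar, the same comparison works with dates in place of week numbers.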

### 6. Content Pieces Needed
List every content asset required for the campaign:
- Asset name and type (blog post, email, social post, ad creative, landing page, etc.)
- Brief description of what it should contain
- Priority (must-have vs. nice-to-have)
- Suggested timeline for creation

### 7. Success Metrics
Define KPIs aligned to the campaign objective:
- Primary KPI with target number
- Secondary KPIs (3-5)
- How each metric will be tracked
- Reporting cadence recommendation

If ~~product analytics is connected, reference any available historical performance benchmarks to inform targets.

### 8. Budget Allocation (if budget provided)
- Breakdown by channel or activity
- Production costs vs. distribution costs
- Contingency recommendation (typically 10-15%)

### 9. Risks and Mitigations
- 2-3 potential risks (timeline, audience mismatch, channel underperformance)
- Mitigation strategy for each

### 10. Next Steps
- Immediate action items to kick off the campaign
- Stakeholder approvals needed
- Key decision points

## Planning Reference

### Campaign Framework: Objective, Audience, Message, Channel, Measure

Every campaign should be built on this five-part framework:

#### Objective
Define what success looks like before planning anything else.

- **Awareness**: increase brand or product visibility (measured by reach, impressions, share of voice)
- **Consideration**: drive engagement and education (measured by content engagement, email signups, webinar attendance)
- **Conversion**: generate leads or sales (measured by signups, demos, purchases, pipeline)
- **Retention**: re-engage existing customers (measured by churn reduction, upsell, NPS)
- **Advocacy**: turn customers into promoters (measured by referrals, reviews, UGC)

Good objectives are SMART: Specific, Measurable, Achievable, Relevant, Time-bound.

Example: "Generate 200 marketing qualified leads from mid-market SaaS companies in North America within 6 weeks of campaign launch."
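
One way to test whether such a goal is achievable is to work backward through the funnel. A minimal sketch using the 200 leads and 6 weeks from this example; the `required_volumes` helper and both conversion rates are hypothetical placeholders, not benchmarks:

```python
from fractions import Fraction
from math import ceil


def required_volumes(mql_target, weeks, lead_to_mql, visit_to_lead):
    """Work backward from an MQL target to leads and visits (hypothetical helper)."""
    leads = ceil(mql_target / lead_to_mql)  # leads needed to yield the MQL target
    visits = ceil(leads / visit_to_lead)    # visits needed to yield those leads
    return {
        "leads": leads,
        "visits": visits,
        "mqls_per_week": ceil(Fraction(mql_target, weeks)),
        "visits_per_week": ceil(Fraction(visits, weeks)),
    }


# Assumed rates: 25% of leads qualify, 5% of visits become leads.
# Fractions keep the division exact before rounding up.
volumes = required_volumes(200, 6, Fraction(25, 100), Fraction(5, 100))
print(volumes)
# {'leads': 800, 'visits': 16000, 'mqls_per_week': 34, 'visits_per_week': 2667}
```

If the implied weekly traffic is far above what the chosen channels have delivered before, revisit the target, timeline, or budget.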

#### Audience
Define who you are trying to reach with enough specificity to guide messaging and channel decisions.

- **Demographics and firmographics**: role/title, seniority, company size, industry
- **Psychographics**: motivations, pain points, goals, objections
- **Behavioral**: where they consume content, how they buy, what they have engaged with before
- **Buying stage**: are they unaware of the problem, researching solutions, or ready to buy?

Create a brief audience profile (not a full persona) for campaign planning:
> "[Role] at [company type] who is struggling with [pain point] and looking for [desired outcome]. They typically discover solutions through [channels] and care most about [priorities]."

#### Message
Craft the core message and supporting points that will resonate with the audience.

- **Core message**: one sentence that captures what you want the audience to think, feel, or do
- **Supporting messages**: 3-4 points that provide evidence, address objections, or elaborate on benefits
- **Proof points**: data, case studies, testimonials, or third-party validation for each supporting message
- **Differentiation**: what makes your offering different from alternatives (including doing nothing)

Message hierarchy:
1. Why should I care? (addresses the pain point or opportunity)
2. What is the solution? (positions your offering)
3. Why you? (differentiates from alternatives)
4. What should I do? (call to action)

#### Channel
Select channels based on where your audience is, not where you are most comfortable. See the Channel Selection Guide below.

#### Measure
Define how you will know the campaign worked. See Success Metrics by Campaign Type below.

### Channel Selection Guide

#### Owned Channels

| Channel | Best For | Typical Metrics | Effort |
|---------|----------|----------------|--------|
| Blog/Website | SEO, thought leadership, education | Traffic, time on page, conversions | Medium |
| Email | Nurture, retention, announcements | Open rate, CTR, conversions | Low-Medium |
| Social (organic) | Awareness, community, brand building | Engagement, reach, follower growth | Medium |
| Webinars | Education, lead gen, product demos | Registrations, attendance, pipeline | High |
| Podcast | Thought leadership, brand awareness | Downloads, subscriber growth | High |

#### Earned Channels

| Channel | Best For | Typical Metrics | Effort |
|---------|----------|----------------|--------|
| PR/Media | Awareness, credibility, launches | Coverage, share of voice, referral traffic | High |
| Guest content | Audience expansion, SEO, credibility | Referral traffic, backlinks | Medium |
| Influencer/Partner | Audience expansion, trust | Reach, engagement, referral conversions | Medium-High |
| Community | Awareness, trust, feedback | Mentions, engagement, referral traffic | Medium |
| Reviews/Ratings | Credibility, SEO, consideration | Review volume, rating, conversion lift | Low-Medium |

#### Paid Channels

| Channel | Best For | Typical Metrics | Effort |
|---------|----------|----------------|--------|
| Search ads (SEM) | High-intent lead capture | CPC, CTR, conversion rate, CPA | Medium |
| Social ads | Awareness, retargeting, lead gen | CPM, CPC, CTR, CPA, ROAS | Medium |
| Display/Programmatic | Awareness, retargeting | Impressions, CPM, view-through conversions | Low-Medium |
| Sponsored content | Thought leadership, lead gen | Engagement, leads, cost per lead | Medium |
| Events/Sponsorships | Relationship building, brand | Leads, meetings, pipeline influenced | High |
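
Most paid-channel metrics in this table are ratios of the same five inputs. A minimal sketch using their standard definitions; the `paid_metrics` helper and the sample figures are hypothetical, and which revenue counts as attributed depends on your attribution model:

```python
def ratio(numerator, denominator):
    """Divide, returning None when there is nothing to divide by."""
    return numerator / denominator if denominator else None


def paid_metrics(spend, impressions, clicks, conversions, revenue):
    """Compute common paid-channel ratios (hypothetical helper)."""
    return {
        "CPM": ratio(1000 * spend, impressions),  # cost per 1,000 impressions
        "CTR": ratio(clicks, impressions),        # click-through rate
        "CPC": ratio(spend, clicks),              # cost per click
        "CVR": ratio(conversions, clicks),        # conversion rate per click
        "CPA": ratio(spend, conversions),         # cost per acquisition
        "ROAS": ratio(revenue, spend),            # return on ad spend
    }


# Hypothetical figures for illustration only.
metrics = paid_metrics(
    spend=5_000, impressions=400_000, clicks=4_000, conversions=100, revenue=15_000
)
print(metrics)
# {'CPM': 12.5, 'CTR': 0.01, 'CPC': 1.25, 'CVR': 0.025, 'CPA': 50.0, 'ROAS': 3.0}
```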

#### Channel Selection Criteria
When choosing channels, consider:
- Where does your target audience spend time?
- Which buying stage are you targeting? (awareness channels vs. conversion channels)
- What is your budget? (paid channels require spend; owned/earned require time)
- What content assets do you already have or can you produce?
- What has worked in the past? (reference historical data if available)
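
These five questions can be turned into a rough comparison. A minimal sketch of a weighted scoring matrix, which is one possible technique rather than part of the framework; the criterion names, weights, and 1-5 scores are hypothetical judgment calls:

```python
# Hypothetical weights, one per question above.
WEIGHTS = {
    "audience_fit": 3,
    "stage_fit": 3,
    "budget_fit": 2,
    "assets_ready": 1,
    "past_results": 1,
}


def rank_channels(scores, weights=WEIGHTS):
    """Return (channel, weighted score) pairs, highest score first."""
    totals = {
        channel: sum(weights[c] * ratings[c] for c in weights)
        for channel, ratings in scores.items()
    }
    return sorted(totals.items(), key=lambda item: item[1], reverse=True)


# Hypothetical 1-5 ratings, listed in the same order as WEIGHTS.
scores = {
    "Search ads": dict(zip(WEIGHTS, [4, 5, 2, 3, 4])),
    "Email": dict(zip(WEIGHTS, [4, 4, 5, 4, 5])),
    "Podcast": dict(zip(WEIGHTS, [2, 2, 3, 1, 1])),
}

print(rank_channels(scores))  # [('Email', 43), ('Search ads', 38), ('Podcast', 20)]
```

The ranking is only as good as the ratings, so treat it as a starting point for discussion.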

### Content Calendar Creation

#### Calendar Planning Process
1. **Start with milestones**: campaign launch, event dates, product releases, seasonal moments
2. **Work backward**: what needs to be live and when? What is the production lead time?
3. **Map content to funnel stages**: ensure coverage across awareness, consideration, and conversion
4. **Batch by theme**: group related content pieces into one- or two-week themes
5. **Balance channels**: do not rely too heavily on one channel; ensure the audience sees the campaign across touchpoints
6. **Build in flexibility**: leave 20% of calendar slots open for reactive or opportunistic content

#### Content Cadence Guidelines
- **Blog**: 1-4 posts per week depending on team size and goals
- **Email newsletter**: weekly or every two weeks for most audiences
- **Social media**: 3-7 posts per week per platform (varies by platform)
- **Paid campaigns**: continuous during campaign window with creative refreshes every 2-4 weeks
- **Webinars**: monthly or quarterly depending on resources
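
Combining a cadence with the 20% of slots left open for reactive content gives the number of pieces to plan up front. A minimal sketch, assuming a 6-week campaign and cadences picked from the ranges above; the `plan_slots` helper and per-channel rounding are assumptions:

```python
from math import ceil


def plan_slots(weeks, per_week, open_pct=20):
    """Split each channel's slots into planned and open (hypothetical helper)."""
    result = {}
    for channel, cadence in per_week.items():
        total = weeks * cadence
        # Assumption: round the reserve up so every active channel keeps an open slot.
        open_slots = ceil(total * open_pct / 100)
        result[channel] = {"planned": total - open_slots, "open": open_slots}
    return result


# Hypothetical cadences (pieces per week).
slots = plan_slots(6, {"Blog": 2, "Email": 1, "Social": 5})
print(slots["Blog"])    # {'planned': 9, 'open': 3}
print(slots["Email"])   # {'planned': 4, 'open': 2}
print(slots["Social"])  # {'planned': 24, 'open': 6}
```

Rounding up per channel can leave slightly more than 20% open overall (11 of 48 slots here).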

#### Production Timeline Benchmarks
- Blog post: 3-5 business days (research, draft, review, publish)
- Email campaign: 2-3 business days (copy, design, test, send)
- Social media posts: 1-2 business days (draft, design, schedule)
- Landing page: 5-7 business days (copy, design, development, QA)
- Video content: 2-4 weeks (script, production, editing)
- Ebook/whitepaper: 2-4 weeks (outline, draft, design, review)
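
These lead times feed the "work backward" step of calendar planning. A minimal sketch that finds the latest start date for each asset, assuming the upper end of each range, a Monday-Friday week, and 4 weeks counted as 20 business days; the go-live date and the `latest_start` helper are hypothetical:

```python
from datetime import date, timedelta

# Upper end of each benchmark, in business days (assumption: 1 week = 5 days).
LEAD_TIMES = {
    "Blog post": 5,
    "Email campaign": 3,
    "Social media posts": 2,
    "Landing page": 7,
    "Video content": 20,
    "Ebook/whitepaper": 20,
}


def latest_start(go_live, business_days, holidays=frozenset()):
    """Step back from go_live, counting only weekdays that are not holidays."""
    day = go_live
    remaining = business_days
    while remaining > 0:
        day -= timedelta(days=1)
        if day.weekday() < 5 and day not in holidays:  # Monday=0 ... Friday=4
            remaining -= 1
    return day


go_live = date(2025, 9, 15)  # hypothetical launch date (a Monday)
for asset, days in LEAD_TIMES.items():
    print(f"{asset}: start by {latest_start(go_live, days)}")

print(latest_start(go_live, LEAD_TIMES["Landing page"]))  # 2025-09-04
```

Pass team holidays through `holidays` so they are not counted as production days.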

### Budget Allocation Approaches

#### Percentage of Revenue Method
- Industry benchmark: 5-15% of revenue for marketing, with B2B typically at 5-10% and B2C at 10-15%
- Startups and growth-stage companies often invest 15-25% of revenue in marketing
- Within the marketing budget, allocate across brand (long-term) and performance (short-term)
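
A worked sketch of the arithmetic, where R is annual revenue, p is the marketing share, and b is the brand share. The symbols and all values (a B2B company with revenue of 10,000,000, an 8% share, and a 40/60 brand/performance split) are hypothetical:

$$
\begin{aligned}
B &= R \times p = 10{,}000{,}000 \times 0.08 = 800{,}000 \\
B_{\text{brand}} &= B \times b = 800{,}000 \times 0.40 = 320{,}000 \\
B_{\text{performance}} &= B \times (1 - b) = 800{,}000 \times 0.60 = 480{,}000
\end{aligned}
$$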

#### Channel Allocation Framework
A common starting framework (adjust based on goals and historical data, and pick values within the ranges so the total comes to 100%):

| Category | Percentage of Budget | Examples |
|----------|---------------------|----------|
| Paid acquisition | 30-40% | Search ads, social ads, display |
| Content production | 20-30% | Blog, video, design, ebooks |
| Events and sponsorships | 10-20% | Conferences, webinars, meetups |
| Tools and technology | 10-15% | Analytics, automation, CRM |
| Testing and experimentation | 5-10% | New channels, A/B tests, pilots |
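
The ranges total 75% at the low end, 115% at the high end, and 95% at the midpoints, so they need scaling before use. A minimal sketch, assuming contingency comes off the top and the midpoints are rescaled to fill the remainder; the `allocate` helper and the 100,000 budget are hypothetical:

```python
# (low %, high %) from the table above.
RANGES = {
    "Paid acquisition": (30, 40),
    "Content production": (20, 30),
    "Events and sponsorships": (10, 20),
    "Tools and technology": (10, 15),
    "Testing and experimentation": (5, 10),
}


def allocate(total, contingency_pct=10):
    """Split a budget by normalized range midpoints (hypothetical helper)."""
    # Assumption: contingency is set aside before the categories are funded.
    contingency = total * contingency_pct / 100
    working = total - contingency
    midpoints = {name: (low + high) / 2 for name, (low, high) in RANGES.items()}
    scale = sum(midpoints.values())  # 95, so each share is divided by 95, not 100
    split = {name: working * mid / scale for name, mid in midpoints.items()}
    split["Contingency"] = contingency
    return split


budget = allocate(100_000)  # hypothetical total
for name, amount in budget.items():
    print(f"{name}: {amount:,.2f}")
```

After rescaling, each category still falls within its range as a share of the working budget (for example, paid acquisition lands at about 36.8%).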

#### Budget Optimization Principles
- Start with your highest-confidence channel and allocate 60-70% of paid budget there
- Reserve 15-20% for testing new channels or tactics
- Shift budget monthly based on performance data (do not set and forget)
- Account for production costs, not just media spend
- Include a 10-15% contingency for unexpected opportunities or overruns
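
The first three principles can be sketched as an initial split plus a monthly adjustment. This assumes the testing reserve is a share of paid budget and uses a simple rule of moving 10% of the worst-CPA channel's budget to the best-CPA channel; that rule, both helpers, and all figures are hypothetical:

```python
def split_paid(paid_budget, top_pct=65, test_pct=15):
    """Initial paid split (assumption: both percentages apply to paid budget)."""
    top = paid_budget * top_pct / 100
    test = paid_budget * test_pct / 100
    return {"top_channel": top, "testing": test, "other": paid_budget - top - test}


def monthly_shift(budgets, cpa, shift_pct=10):
    """Move a share of the highest-CPA budget to the lowest-CPA channel."""
    best = min(cpa, key=cpa.get)   # cheapest acquisitions last month
    worst = max(cpa, key=cpa.get)  # most expensive acquisitions last month
    moved = budgets[worst] * shift_pct / 100
    updated = dict(budgets)        # leave the input unchanged
    updated[worst] -= moved
    updated[best] += moved
    return updated


# Hypothetical paid budget and last month's CPA per channel.
initial = split_paid(35_000)
print(initial)  # {'top_channel': 22750.0, 'testing': 5250.0, 'other': 7000.0}

current = {"search": initial["top_channel"], "social": initial["other"]}
shifted = monthly_shift(current, {"search": 80, "social": 50})
print(shifted)  # {'search': 20475.0, 'social': 9275.0}
```

Capping the shift limits overreaction to one noisy month, and CPA can rise as a channel receives more spend.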

### Success Metrics by Campaign Type

#### Awareness Campaign
| Metric | What It Measures |
|--------|-----------------|
| Reach/Impressions | How many unique people saw the campaign (reach) and how many times it was displayed (impressions) |
| Brand mention volume | Increase in brand conversations |
| Share of voice | Your mentions vs. competitors |
| Direct traffic | People coming to your site unprompted |
| Social follower growth | Audience building |
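
A worked sketch of mention-based share of voice and of average frequency, which links impressions to reach. The counts and the two-competitor set are hypothetical, and the result shifts with which competitors you include:

$$
\begin{aligned}
\text{Share of voice} &= \frac{\text{your mentions}}{\text{your mentions} + \text{competitor mentions}} = \frac{300}{300 + 500 + 200} = 30\% \\
\text{Frequency} &= \frac{\text{impressions}}{\text{reach}} = \frac{400{,}000}{100{,}000} = 4
\end{aligned}
$$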

#### Lead Generation Campaign
| Metric | What It Measures |
|--------|-----------------|
| Total leads | Volume of new contacts |
| Marketing qualified leads (MQLs) | Leads meeting quality threshold |
| Cost per lead (CPL) | Efficiency of spend |
| Lead-to-MQL conversion rate | Quality of leads generated |
| Pipeline influenced | Revenue opportunity created |
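
CPL and lead-to-MQL rate are best read together, because cheap leads can produce expensive MQLs. A minimal sketch; the `lead_metrics` helper, the derived cost-per-MQL figure, and both channels' numbers are hypothetical:

```python
def lead_metrics(spend, leads, mqls):
    """Volume and quality ratios for one channel (assumes non-zero counts)."""
    return {
        "cpl": spend / leads,         # efficiency of spend
        "lead_to_mql": mqls / leads,  # quality of leads
        "cost_per_mql": spend / mqls, # both effects combined
    }


# Hypothetical channels with equal spend.
channel_a = lead_metrics(spend=10_000, leads=500, mqls=50)
channel_b = lead_metrics(spend=10_000, leads=250, mqls=100)

print(channel_a)  # {'cpl': 20.0, 'lead_to_mql': 0.1, 'cost_per_mql': 200.0}
print(channel_b)  # {'cpl': 40.0, 'lead_to_mql': 0.4, 'cost_per_mql': 100.0}
```

Here channel A wins on CPL, but channel B delivers each MQL at half the cost.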

#### Product Launch Campaign
| Metric | What It Measures |
|--------|-----------------|
| Signups or trials | Adoption of new product |
| Activation rate | Users who complete key first action |
| Media coverage | Earned media hits |
| Social buzz | Mentions, shares, engagement spike |
| Feature adoption | Usage of specific launched features |
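
A worked sketch of the two rate metrics, assuming activation is measured against signups and feature adoption against active users. The denominators and all counts are hypothetical, so state your own definitions in the brief:

$$
\begin{aligned}
\text{Activation rate} &= \frac{\text{signups completing the key first action}}{\text{signups}} = \frac{450}{1{,}500} = 30\% \\
\text{Feature adoption} &= \frac{\text{users of the launched feature}}{\text{active users}} = \frac{200}{1{,}000} = 20\%
\end{aligned}
$$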

#### Retention/Engagement Campaign
| Metric | What It Measures |
|--------|-----------------|
| Churn rate change | Customer retention improvement |
| Engagement rate | Interactions with campaign content |
| NPS or CSAT change | Satisfaction improvement |
| Upsell/cross-sell revenue | Expansion revenue |
| Feature adoption | Usage of promoted features |
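
Churn and NPS are reported as changes, so both need a baseline. A minimal sketch using the standard NPS bands (promoters 9-10, detractors 0-6) and customer-count churn; the helper names and sample data are hypothetical:

```python
def churn_pct(lost, customers_at_start):
    """Customer churn for one period, as a percentage."""
    return 100 * lost / customers_at_start


def nps(responses):
    """Net Promoter Score: % promoters minus % detractors, from -100 to 100."""
    promoters = sum(1 for r in responses if r >= 9)
    detractors = sum(1 for r in responses if r <= 6)
    return 100 * (promoters - detractors) / len(responses)


# Hypothetical periods of equal length, before and during the campaign.
churn_change = churn_pct(40, 1_000) - churn_pct(50, 1_000)
print(churn_change)  # -1.0 (percentage points; negative means retention improved)

# Hypothetical 0-10 survey responses.
print(nps([10, 9, 9, 8, 7, 6, 10, 3, 9, 8]))  # 30.0
```

A before/after change can also reflect seasonality, so a holdout group gives a cleaner comparison where one is available.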

#### Event/Webinar Campaign
| Metric | What It Measures |
|--------|-----------------|
| Registrations | Interest generated |
| Attendance rate | Share of registrants who attend |
| Engagement during event | Questions, polls, chat activity |
| Post-event conversions | Leads or pipeline from attendees |
| Content repurposing reach | Downstream audience from recordings |
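
A worked sketch of how the event funnel chains together, assuming only live attendees are counted. All counts are hypothetical:

$$
\begin{aligned}
\text{Attendance rate} &= \frac{\text{attendees}}{\text{registrations}} = \frac{180}{400} = 45\% \\
\text{Post-event conversion rate} &= \frac{\text{converted attendees}}{\text{attendees}} = \frac{27}{180} = 15\%
\end{aligned}
$$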

## Output

Present the full campaign brief with clear headings and formatting. After the brief, ask:

"Would you like me to:
- Dive deeper into any section?
- Draft specific content pieces from the calendar?
- Create a competitive analysis to inform the messaging?
- Adjust the plan for a different budget or timeline?"
