---
name: competitive-brief
description: Research competitors and generate a positioning and messaging comparison with content gaps, opportunities, and threats. Use when building sales battlecards, when finding positioning gaps and messaging angles competitors haven't claimed, or when a competitor makes a move and you need to assess the impact.
argument-hint: "<competitor or market segment>"
---

# Competitive Brief

> If you see unfamiliar placeholders or need to check which tools are connected, see [CONNECTORS.md](../../CONNECTORS.md).

Research competitors and generate a structured competitive analysis comparing positioning, messaging, content strategy, and market presence.

## Trigger

User runs `/competitive-brief` or asks for a competitive analysis, competitor research, or market comparison.

## Inputs

Gather the following from the user:

1. **Competitor name(s)** — one or more competitors to analyze (required)

2. **Your company/product context** (optional but recommended):
   - What you sell and to whom
   - Your positioning or value proposition
   - Key differentiators you want to highlight

3. **Focus areas** (optional — if not specified, cover all):
   - Messaging and positioning
   - Product and feature comparison
   - Content and thought leadership strategy
   - Recent announcements and news
   - Pricing and packaging (if publicly available)
   - Market presence and audience

## Research Process

For each competitor, use web search to research:

1. **Company website** — homepage messaging, product pages, about page, pricing page
2. **Recent news** — press releases, funding announcements, product launches, partnerships (last 6 months)
3. **Content strategy** — blog topics, resource types, social media presence, webinars, podcasts
4. **Review sites and comparisons** — third-party comparisons, analyst mentions, customer review themes
5. **Job postings** — hiring signals that indicate strategic direction (optional)

### Research Sources

Gather intelligence from these categories of sources:

#### Primary Sources (Direct from Competitor)
- **Website**: homepage, product pages, pricing, about page, careers
- **Blog and resource center**: content themes, publishing frequency, depth
- **Social media profiles**: messaging, engagement, content strategy
- **Product demos and free trials**: UX, features, onboarding experience
- **Webinars and events**: topics, speakers, audience engagement
- **Press releases and newsroom**: announcements, partnerships, milestones
- **Job postings**: hiring signals that reveal strategic priorities (e.g., hiring for a new product line or market)

#### Secondary Sources (Third-Party)
- **Review sites**: G2, Capterra, TrustRadius, Product Hunt — customer sentiment themes
- **Analyst reports**: Gartner, Forrester, IDC — market positioning and category placement
- **News coverage**: TechCrunch, industry publications — funding, partnerships, narrative
- **Social listening**: mentions, sentiment, share of voice across social platforms
- **SEO tools**: keyword rankings, organic traffic estimates, content gaps
- **Financial filings**: revenue, growth rate, investment areas (for public companies)
- **Community forums**: public forums (e.g., Reddit, Discourse) and industry chat groups (e.g., Slack communities) for user sentiment

### Research Cadence
- **Deep competitive analysis**: quarterly (full research across all sources)
- **Competitive monitoring**: monthly (scan for new announcements, content, messaging changes)
- **Real-time alerts**: ongoing (set up alerts for competitor brand mentions, press, job postings)
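
The scheduled parts of this cadence can be tracked with a small date check. This is a minimal sketch, assuming "quarterly" means roughly 90 days and "monthly" roughly 30 days; the `due_activities` helper and the sample dates are hypothetical.

```python
from datetime import date, timedelta

# Assumption: quarterly and monthly are approximated as 90 and 30 days.
CADENCE = {
    "deep analysis": timedelta(days=90),
    "monitoring": timedelta(days=30),
}


def due_activities(last_run: dict[str, date], today: date) -> list[str]:
    """Hypothetical helper: list activities whose interval has elapsed."""
    # An activity with no recorded run also counts as due.
    return [
        name
        for name, interval in CADENCE.items()
        if name not in last_run or today - last_run[name] >= interval
    ]


# Hypothetical dates for illustration.
last_run = {"deep analysis": date(2025, 1, 10), "monitoring": date(2025, 2, 1)}
print(due_activities(last_run, today=date(2025, 3, 10)))
# ['monitoring']
```

Real-time alerts are left out because they are triggered by events rather than by a schedule.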

## Competitive Brief Structure

### 1. Executive Summary
- 2-3 sentence overview of the competitive landscape
- Key takeaway: your biggest opportunity and biggest threat

### 2. Competitor Profiles

For each competitor:

#### Company Overview
- What they do (one-sentence positioning)
- Target audience
- Company size/stage indicators (funding, employee count if available)
- Key recent developments

#### Messaging Analysis
- Primary tagline or headline
- Core value proposition
- Key messaging themes (3-5)
- Tone and voice characterization
- How they describe the problem they solve

#### Product/Solution Positioning
- How they categorize their product
- Key features they emphasize
- Claimed differentiators
- Pricing approach (if publicly available)

#### Content Strategy
- Blog frequency and topics
- Content types produced (ebooks, webinars, case studies, tools)
- Social media presence and engagement approach
- Thought leadership themes
- SEO strategy observations (what terms they appear to target)

#### Strengths
- What they do well
- Where their messaging resonates
- Competitive advantages

#### Weaknesses
- Gaps in their messaging or positioning
- Areas where they are vulnerable
- Customer complaints or criticism themes (from reviews)

### 3. Messaging Comparison Matrix

| Dimension | Your Company | Competitor A | Competitor B |
|-----------|-------------|--------------|--------------|
| Primary tagline | ... | ... | ... |
| Target buyer | ... | ... | ... |
| Key differentiator | ... | ... | ... |
| Tone/voice | ... | ... | ... |
| Core value prop | ... | ... | ... |

(Include the "Your Company" column only if the user provided their positioning context.)
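
One way to build the matrix from research notes, with the user's column made optional, is sketched here. The `comparison_matrix` helper, the dictionary layout, and the "Not found" filler for missing cells are assumptions.

```python
from typing import Optional

DIMENSIONS = [
    "Primary tagline",
    "Target buyer",
    "Key differentiator",
    "Tone/voice",
    "Core value prop",
]


def comparison_matrix(
    competitors: dict[str, dict[str, str]],
    own: Optional[dict[str, str]] = None,
) -> str:
    """Hypothetical helper: render the comparison as a markdown table."""
    # Add the user's column only when positioning context was provided.
    columns = {"Your Company": own, **competitors} if own else dict(competitors)
    header = ["Dimension", *columns]
    rows = [header, ["---"] * len(header)]
    for dimension in DIMENSIONS:
        # Assumption: mark missing research explicitly; escape pipes so cells stay intact.
        cells = [
            profile.get(dimension, "Not found").replace("|", "\\|")
            for profile in columns.values()
        ]
        rows.append([dimension, *cells])
    return "\n".join("| " + " | ".join(row) + " |" for row in rows)


# Hypothetical research note for illustration.
print(comparison_matrix({"Competitor A": {"Target buyer": "Marketing ops"}}))
```

Marking empty cells as "Not found" keeps research gaps visible instead of inviting a guess.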

### 4. Content Gap Analysis
- Topics your competitors cover that you do not (or vice versa)
- Content formats they use that you could adopt
- Keywords or themes they own vs. opportunities they have missed

### 5. Opportunities
- Positioning gaps you can exploit
- Messaging angles your competitors have not claimed
- Audience segments they are underserving
- Content or channel opportunities

### 6. Threats
- Areas where competitors are strong and you are vulnerable
- Trends that favor their positioning
- Recent moves that could shift the market

### 7. Recommended Actions
- 3-5 specific, actionable recommendations based on the analysis
- Quick wins (things you can act on this week)
- Strategic moves (longer-term positioning or content investments)

## Analysis Frameworks

### Messaging Comparison Frameworks

#### Value Proposition Comparison

For each competitor, document:
- **Promise**: what they promise the customer will achieve
- **Evidence**: how they prove the promise (data, testimonials, demos)
- **Mechanism**: how their product delivers on the promise (the "how it works")
- **Uniqueness**: what they claim only they can do

#### Narrative Analysis

Identify each competitor's story arc:
- **Villain**: what problem or enemy they position against (status quo, legacy tools, complexity)
- **Hero**: who is the hero in their story (the customer? the product? the team?)
- **Transformation**: what before-and-after change do they promise?
- **Stakes**: what happens if the buyer does not act?

The story arc reveals each competitor's positioning strategy and the emotional appeals it relies on.

#### Messaging Strengths and Vulnerabilities

For each competitor's messaging, assess:
- **Clarity**: can a first-time visitor understand what they do in 5 seconds?
- **Differentiation**: is their positioning distinct or generic?
- **Proof**: do they back up claims with evidence?
- **Consistency**: is messaging consistent across channels?
- **Resonance**: does their messaging address real customer pain points?

### Content Gap Analysis Methodology

#### Content Audit Comparison

Map content across competitors by:

| Topic/Theme | Your Content | Competitor A | Competitor B | Gap? |
|-------------|-------------|--------------|--------------|------|
| [Topic 1] | Blog post, ebook | Blog series, webinar | Nothing | Opportunity for B |
| [Topic 2] | Nothing | Whitepaper | Blog post, video | Gap for you |
| [Topic 3] | Case study | Nothing | Case study | Parity |

#### Content Type Coverage

| Content Format | You | Comp A | Comp B | Comp C |
|----------------|-----|--------|--------|--------|
| Blog posts | Y | Y | Y | Y |
| Case studies | Y | Y | N | Y |
| Ebooks/Whitepapers | N | Y | Y | N |
| Webinars | Y | Y | Y | N |
| Podcast | N | N | Y | N |
| Video content | N | Y | Y | Y |
| Interactive tools | N | N | N | Y |
| Templates/Resources | Y | N | Y | N |
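
The coverage table can be read mechanically to find formats you lack. This sketch encodes the sample rows as Y/N strings; the `format_gaps` helper and the choice to rank by number of competitors using a format are assumptions.

```python
# Flags follow the table's column order: You, Comp A, Comp B, Comp C.
COVERAGE = {
    "Blog posts": "YYYY",
    "Case studies": "YYNY",
    "Ebooks/Whitepapers": "NYYN",
    "Webinars": "YYYN",
    "Podcast": "NNYN",
    "Video content": "NYYY",
    "Interactive tools": "NNNY",
    "Templates/Resources": "YNYN",
}


def format_gaps(coverage: dict[str, str]) -> list[tuple[str, int]]:
    """Hypothetical helper: formats you lack that at least one competitor uses."""
    gaps = [
        (fmt, flags[1:].count("Y"))
        for fmt, flags in coverage.items()
        if flags[0] == "N" and "Y" in flags[1:]
    ]
    # Assumption: a format used by more competitors ranks higher.
    return sorted(gaps, key=lambda gap: gap[1], reverse=True)


print(format_gaps(COVERAGE))
# [('Video content', 3), ('Ebooks/Whitepapers', 2), ('Podcast', 1), ('Interactive tools', 1)]
```

A high count may point to a format buyers already expect, while a low count may point to a format with less competition.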

#### Identifying Content Opportunities
1. **Topics they cover that you do not**: potential gaps in your content strategy
2. **Topics you cover that they do not**: potential differentiators to amplify
3. **Formats they use that you do not**: format gaps that could reach new audiences
4. **Audience segments they address that you do not**: audiences you may be underserving
5. **Search terms they rank for that you do not**: SEO content gaps
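
Each of these five checks is a set difference between your list and the combined competitor lists. A minimal sketch follows, assuming items can be matched after trimming and lowercasing; the `compare_coverage` helper and the sample topics are hypothetical.

```python
def normalize(items: set[str]) -> set[str]:
    # Assumption: case and surrounding whitespace do not distinguish items.
    return {item.strip().lower() for item in items}


def compare_coverage(
    yours: set[str], competitors: dict[str, set[str]]
) -> dict[str, list[str]]:
    """Hypothetical helper: compare your items with all competitors' items."""
    mine = normalize(yours)
    # Pool every competitor's items into one set.
    theirs = normalize(set().union(*competitors.values()))
    return {
        "gaps": sorted(theirs - mine),             # they cover it, you do not
        "differentiators": sorted(mine - theirs),  # you cover it, none of them do
    }


# Hypothetical topics for illustration.
result = compare_coverage(
    {"Attribution", "Campaign planning"},
    {"A": {"attribution", "Lead scoring"}, "B": {"Lead scoring", "ABM"}},
)
print(result)
# {'gaps': ['abm', 'lead scoring'], 'differentiators': ['campaign planning']}
```

The same call works for formats, audience segments, or search terms. Synonyms still need to be merged by hand before comparing.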

#### Content Quality Assessment
- Depth: surface-level or comprehensive?
- Freshness: regularly updated or stale?
- Engagement: do posts get comments, shares, links?
- Production value: text-only or multimedia?
- Thought leadership: original insights or rehashed content?

### Positioning Strategy

#### Positioning Statement Framework

Define the positioning statement for your company, and reverse-engineer one for each competitor:

> For [target audience], [product/company] is the [category] that [key benefit/differentiator] because [reason to believe].

Example:
> For mid-market SaaS marketing teams, Acme is the campaign management platform that unifies planning and execution in one workspace because it is built on a single data model that eliminates tool fragmentation.
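
Storing the five slots as separate fields makes statements easier to compare slot by slot. This sketch fills the template with the Acme example; the `Positioning` class and its field names are hypothetical.

```python
from dataclasses import dataclass


@dataclass(frozen=True)
class Positioning:
    """Hypothetical record with one field per slot in the template."""

    audience: str
    product: str
    category: str
    benefit: str
    reason: str

    def statement(self) -> str:
        # Fill the slots in template order.
        return (
            f"For {self.audience}, {self.product} is the {self.category} "
            f"that {self.benefit} because {self.reason}."
        )


acme = Positioning(
    audience="mid-market SaaS marketing teams",
    product="Acme",
    category="campaign management platform",
    benefit="unifies planning and execution in one workspace",
    reason="it is built on a single data model that eliminates tool fragmentation",
)
print(acme.statement())
```

If two companies share the same `audience` and `category`, any differentiation has to come from `benefit` or `reason`.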

#### Positioning Map

Plot competitors on a 2x2 matrix using the two most important dimensions for your market:

Common axis pairs:
- **Price vs. Capability** (low cost / basic vs. premium / full-featured)
- **Ease of Use vs. Power** (simple / limited vs. complex / flexible)
- **SMB Focus vs. Enterprise Focus** (self-serve / individual vs. sales-led / team)
- **Point Solution vs. Platform** (does one thing well vs. does many things)
- **Innovative vs. Established** (new approach vs. proven track record)

Identify which quadrant is underserved or where your differentiation is strongest.
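
Quadrant assignment can be sketched as a midpoint split on each axis. The 0-10 scale, the midpoint of 5, the `quadrants` helper, and all scores are assumptions for illustration, not research data.

```python
from itertools import product


def quadrants(
    scores: dict[str, tuple[float, float]], midpoint: float = 5.0
) -> dict[tuple[str, str], list[str]]:
    """Hypothetical helper: place each company in one cell of a 2x2 map."""
    # Start with all four cells so empty quadrants remain visible.
    grid = {cell: [] for cell in product(("low", "high"), repeat=2)}
    for name, (x, y) in scores.items():
        # Assumption: a score equal to the midpoint counts as "high".
        cell = (
            "high" if x >= midpoint else "low",
            "high" if y >= midpoint else "low",
        )
        grid[cell].append(name)
    return grid


# Hypothetical 0-10 scores: x = SMB to enterprise, y = point solution to platform.
scores = {"You": (3, 8), "Comp A": (8, 9), "Comp B": (7, 6), "Comp C": (2, 3)}
grid = quadrants(scores)
empty = [cell for cell, names in grid.items() if not names]
print(empty)
# [('high', 'low')]
```

An empty quadrant is only a lead: it may be empty because few buyers want that combination.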

#### Category Strategy
- **Create a new category**: if you do something genuinely different, define and own the category (high risk, high reward)
- **Reframe the existing category**: change how buyers evaluate the category to favor your strengths
- **Win the existing category**: compete directly on recognized criteria and out-execute
- **Niche within the category**: own a specific segment, use case, or audience

#### Positioning Pitfalls to Avoid
- Positioning against a competitor rather than for a customer need
- Claiming too many differentiators (pick 1-2 that matter most)
- Using category jargon the customer does not use
- Positioning on features rather than outcomes
- Changing positioning too frequently (confuses the market)

### Battlecard Creation

A competitive battlecard is a one-page reference for sales and marketing teams. Include:

#### Header
- Competitor name and logo
- Last updated date
- Competitive win rate (if tracked)

#### Quick Overview
- What they do (one sentence)
- Their target customer
- Pricing model summary
- Key recent developments

#### Their Pitch
- How they describe themselves
- Their primary tagline
- Their top 3 claimed differentiators

#### Strengths (Be Honest)
- Where they genuinely compete well
- What customers like about them (from reviews)
- Features or capabilities where they lead

#### Weaknesses
- Consistent customer complaints (from reviews)
- Technical limitations
- Gaps in their offering
- Areas where customers report dissatisfaction

#### Our Differentiators
- 3-5 specific ways your product or approach is different
- For each: the differentiator, why it matters to the customer, and proof

#### Objection Handling
| If the prospect says... | Respond with... |
|------------------------|----------------|
| "[Competitor] does X too" | "Here is how our approach differs..." |
| "[Competitor] is cheaper" | "Here is what that price difference gets you..." |
| "I've heard good things about [Competitor]" | "They are strong at X. Where we differ is..." |

#### Landmines to Set
Questions to ask prospects early that highlight your advantages:
- "How do you currently handle [area where competitor is weak]?"
- "How important is [capability you have that they lack]?"
- "Have you considered [risk that your product mitigates]?"

#### Landmines to Defuse
Questions competitors might encourage prospects to ask you, with prepared responses.

#### Win/Loss Themes
- Common reasons deals are won against this competitor
- Common reasons deals are lost to this competitor
- What types of prospects favor them vs. you
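
If closed deals are tagged with an outcome and a reason, the themes and the competitive win rate can be tallied together. This is a sketch assuming one primary reason per deal; the `summarize_deals` helper and the sample deals are hypothetical.

```python
from collections import Counter


def summarize_deals(deals: list[tuple[str, str]], top: int = 3) -> dict:
    """Hypothetical helper: tally (outcome, reason) pairs for one competitor."""
    won = Counter(reason for outcome, reason in deals if outcome == "won")
    lost = Counter(reason for outcome, reason in deals if outcome == "lost")
    wins = sum(won.values())
    closed = wins + sum(lost.values())
    return {
        # Assumption: win rate = wins / (wins + losses); None when nothing has closed.
        "win_rate": wins / closed if closed else None,
        "win_themes": won.most_common(top),
        "loss_themes": lost.most_common(top),
    }


# Hypothetical deals for illustration.
deals = [
    ("won", "onboarding"),
    ("won", "onboarding"),
    ("won", "support"),
    ("lost", "price"),
    ("lost", "price"),
]
print(summarize_deals(deals))
# {'win_rate': 0.6, 'win_themes': [('onboarding', 2), ('support', 1)], 'loss_themes': [('price', 2)]}
```

With only a handful of deals, the win rate is noisy, so report the deal count next to it.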

#### Battlecard Maintenance
- Review and update quarterly at minimum
- Update immediately after major competitor announcements
- Incorporate win/loss feedback from the sales team
- Track which objection-handling responses are most effective
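
The two timing rules (quarterly review and updates after major announcements) can be combined into one check against the card's last updated date. A minimal sketch, assuming a quarter is about 90 days; the `needs_update` helper and the sample dates are hypothetical.

```python
from datetime import date


def needs_update(
    last_updated: date,
    major_announcements: list[date],
    today: date,
    max_age_days: int = 90,  # Assumption: one quarter is about 90 days.
) -> bool:
    """Hypothetical helper: flag a battlecard that should be refreshed."""
    too_old = (today - last_updated).days >= max_age_days
    # True if a major announcement landed after the card was last updated.
    overtaken = any(last_updated < day <= today for day in major_announcements)
    return too_old or overtaken


# Hypothetical dates: the card is recent but predates an announcement.
print(needs_update(date(2025, 3, 1), [date(2025, 3, 15)], today=date(2025, 3, 20)))
# True
```

Deciding which announcements count as major remains a judgment call.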

## Output

Present the full competitive brief with clear formatting. State the date of the research so the user knows how current the data is.

After the brief, ask:

"Would you like me to:
- Create a battlecard for your sales team based on this analysis?
- Draft messaging that exploits the positioning gaps identified?
- Dive deeper into any specific competitor?
- Set up a competitive monitoring plan?"
