---
name: content-creation
description: Draft marketing content across channels — blog posts, social media, email newsletters, landing pages, press releases, and case studies. Use when writing any marketing content, when you need channel-specific formatting, SEO-optimized copy, headline options, or calls to action.
user-invocable: false
---

# Content Creation Skill

Guidelines and frameworks for creating effective marketing content across channels.

## Content Type Templates

### Blog Post Structure
1. **Headline**: clear, benefit-driven, includes the primary keyword (aim for 60 characters or fewer so search results are less likely to truncate it).
2. **Introduction** (100-150 words): hook the reader with a question, statistic, bold claim, or relatable scenario. State what the post will cover. Include the primary keyword.
3. **Body sections** (3-5 sections): give each a descriptive subheading (H2) and use H3 for subsections. Cover one core idea per section, with supporting evidence, examples, or data.
4. **Conclusion** (75-100 words): summarize key takeaways, reinforce the main message, and include a call to action.
5. **Meta description**: under 160 characters, includes the primary keyword, gives searchers a reason to click.
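
The length targets in this structure can be checked mechanically before an editorial read. Here is a minimal sketch, assuming the draft is already split into its parts; the function name, parameters, and whitespace-based word count are illustrative assumptions.

```python
def check_blog_lengths(headline, intro, body_sections, conclusion, meta):
    """Hypothetical helper: return one message per length target missed."""
    problems = []
    if len(headline) > 60:
        problems.append(f"headline is {len(headline)} characters (target 60 or fewer)")

    # Assumption: splitting on whitespace is a close enough word count.
    for name, text, low, high in [
        ("introduction", intro, 100, 150),
        ("conclusion", conclusion, 75, 100),
    ]:
        count = len(text.split())
        if not low <= count <= high:
            problems.append(f"{name} has {count} words (target {low}-{high})")

    if not 3 <= len(body_sections) <= 5:
        problems.append(f"body has {len(body_sections)} sections (target 3-5)")
    if len(meta) >= 160:
        problems.append(f"meta description is {len(meta)} characters (target under 160)")
    return problems


# Placeholder text stands in for a real draft.
print(check_blog_lengths(
    headline="7 Proven Ways to Reduce Customer Churn",
    intro="word " * 120,
    body_sections=["first section", "second section"],
    conclusion="word " * 80,
    meta="Seven practical ways to reduce customer churn.",
))  # ['body has 2 sections (target 3-5)']
```

Returning messages instead of raising errors treats the targets as guidance that a writer can choose to override.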

### Social Media Post Structure
- **Hook**: first line grabs attention (question, bold statement, number)
- **Body**: 2-4 concise points or a short narrative
- **CTA**: what the reader should do next (comment, click, share, tag)
- **Hashtags**: 3-5 relevant hashtags (adjust the count per platform)

### Email Newsletter Structure
- **Subject line**: under 50 characters, creates curiosity or states clear value
- **Preview text**: complements the subject line without repeating it
- **Header/hero**: visual anchor and one-line value statement
- **Body sections**: 2-3 content blocks, each scannable with a bold intro sentence
- **Primary CTA**: one clear action per email
- **Footer**: unsubscribe link, company info (including a postal address, which CAN-SPAM requires for US commercial email), social links
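
One rough way to apply the subject line and preview text rules is to measure how many subject words reappear in the preview. This sketch assumes a 50% overlap threshold; that threshold and the function names are illustrative choices, not established standards.

```python
import re


def word_set(text):
    """Return the lowercase words in text, ignoring punctuation."""
    return set(re.findall(r"[a-z0-9']+", text.lower()))


def check_inbox_copy(subject, preview, max_overlap=0.5):
    """Hypothetical helper; max_overlap=0.5 is an assumed threshold."""
    problems = []
    if len(subject) >= 50:
        problems.append("subject line is 50 characters or longer")

    subject_words = word_set(subject)
    if subject_words:
        # Share of distinct subject words that also appear in the preview.
        overlap = len(subject_words & word_set(preview)) / len(subject_words)
        if overlap > max_overlap:
            problems.append("preview text repeats the subject line")
    return problems


print(check_inbox_copy("Your March product update", "Your March product update is here"))
# ['preview text repeats the subject line']
```

Word overlap catches verbatim repetition but misses paraphrase, so a human read is still needed.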

### Landing Page Structure
- **Headline** — primary benefit in under 10 words
- **Subheadline** — elaborates on the headline with supporting context
- **Hero section** — headline, subheadline, primary CTA, supporting image or video
- **Value propositions** — 3-4 benefit-driven sections with icons or images
- **Social proof** — testimonials, logos, stats, case study snippets
- **Objection handling** — FAQ or trust signals
- **Final CTA** — repeat the primary call to action

### Press Release Structure
- **Headline** — factual, newsworthy, under 80 characters
- **Subheadline** — optional, adds context
- **Dateline** — city, state, date
- **Lead paragraph** — who, what, when, where, why in 2-3 sentences
- **Body paragraphs** — supporting details, quotes, context
- **Boilerplate** — company description (standardized)
- **Media contact** — name, email, phone

### Case Study Structure
- **Title** — "[Customer] achieves [result] with [product]"
- **Snapshot** — customer name, industry, company size, product used, key result (sidebar or callout box)
- **Challenge** — what problem the customer faced
- **Solution** — what was implemented and how
- **Results** — quantified outcomes with specific metrics
- **Quote** — customer testimonial
- **CTA** — learn more, get a demo, read more case studies

## Writing Best Practices by Channel

### Blog
- Write at an 8th-grade reading level for broad audiences; adjust up for technical audiences
- Use short paragraphs (2-4 sentences)
- Include subheadings every 200-300 words
- Use bullet points and numbered lists to break up text
- Include at least one data point, example, or quote per section
- Write in active voice
- Front-load key information in each section
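
The reading-level target can be estimated with the Flesch-Kincaid grade formula, one of several readability measures. This is a minimal sketch for English text: the vowel-group syllable counter and function names are assumptions, and the result is approximate.

```python
import re


def count_syllables(word):
    """Assumed heuristic: count vowel groups, then drop a silent final 'e'."""
    word = word.lower()
    count = len(re.findall(r"[aeiouy]+", word))
    if word.endswith("e") and not word.endswith("le") and count > 1:
        count -= 1
    return max(count, 1)


def fk_grade(text):
    """Estimate the Flesch-Kincaid grade level of text."""
    words = re.findall(r"[A-Za-z']+", text)
    if not words:
        raise ValueError("text contains no words")
    # Each run of terminal punctuation counts as one sentence end.
    sentences = max(len(re.findall(r"[.!?]+", text)), 1)
    syllables = sum(count_syllables(w) for w in words)
    return 0.39 * len(words) / sentences + 11.8 * syllables / len(words) - 15.59


draft = "Short sentences help readers scan. Long words slow them down."
print(f"Estimated grade level: {fk_grade(draft):.1f}")
```

A score well above 8 suggests shortening sentences or choosing plainer words; the formula measures only those two things, not clarity.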

### Social Media
- **LinkedIn**: professional but human, paragraph breaks for readability, personal stories and lessons perform well, 1,300 characters is the sweet spot before "see more"
- **Twitter/X**: concise and punchy, strong opening words, threads for longer narratives, engage with replies
- **Instagram**: visual-first captions, storytelling hooks, line breaks for readability, hashtags in first comment or at end
- **Facebook**: conversational tone, questions drive comments, short copy (under 80 characters) tends to get more engagement on link posts

### Email
- Write subject lines that create urgency, curiosity, or state clear value
- Personalize where possible (name, company, behavior)
- One primary CTA per email — make it visually distinct
- Keep body copy scannable: bold key phrases, short paragraphs, bullet points
- Test everything: subject lines, send times, CTA copy, layout
- Mobile-first: most email is read on mobile
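
When testing two versions of an email, a two-proportion z-test is one common way to judge whether a difference in click rate is likely to be noise. The sketch below assumes recipients were split randomly and samples are large; the function name and the counts are made up for illustration.

```python
from math import sqrt
from statistics import NormalDist


def two_proportion_p_value(clicks_a, sent_a, clicks_b, sent_b):
    """Hypothetical helper: two-sided p-value for a difference in click rate."""
    # Pooled rate under the null hypothesis that both versions perform equally.
    pooled = (clicks_a + clicks_b) / (sent_a + sent_b)
    std_error = sqrt(pooled * (1 - pooled) * (1 / sent_a + 1 / sent_b))
    if std_error == 0:
        return 1.0  # nobody clicked, or everybody did: no evidence of a difference
    z = (clicks_b / sent_b - clicks_a / sent_a) / std_error
    return 2 * (1 - NormalDist().cdf(abs(z)))


# Made-up counts: 4% vs. 5% click rate, 5,000 recipients per version.
print(round(two_proportion_p_value(200, 5000, 250, 5000), 3))  # 0.016
```

Fix the sample size before sending; stopping a test as soon as the p-value looks small inflates false positives.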

### Web (Landing Pages, Product Pages)
- Lead with benefits, not features
- Use "you" language — speak to the reader directly
- Minimize jargon unless the audience expects it
- Every section should answer "so what?" from the reader's perspective
- Reduce friction: fewer form fields, clear next steps, trust signals near CTAs

## SEO Fundamentals for Content

### Keyword Strategy
- Identify one primary keyword and 2-3 secondary keywords per piece
- Use the primary keyword in the headline, first paragraph, one subheading, meta description, and URL slug
- Use secondary keywords naturally in body copy and subheadings
- Do not keyword-stuff: write for humans first
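
The five primary-keyword placements can be expressed as a short check. This is a sketch that assumes exact, case-insensitive phrase matching and ASCII slugs; the `Draft` fields and helper names are hypothetical.

```python
import re
from dataclasses import dataclass


@dataclass
class Draft:
    """Hypothetical container for the parts of a draft."""
    headline: str
    first_paragraph: str
    subheadings: list
    meta_description: str
    slug: str


def slugify(text):
    """Lowercase text and join alphanumeric runs with hyphens (ASCII only)."""
    return re.sub(r"[^a-z0-9]+", "-", text.lower()).strip("-")


def missing_placements(keyword, draft):
    """Return the locations that do not contain the primary keyword."""
    kw = keyword.lower()
    found = {
        "headline": kw in draft.headline.lower(),
        "first paragraph": kw in draft.first_paragraph.lower(),
        "subheading": any(kw in s.lower() for s in draft.subheadings),
        "meta description": kw in draft.meta_description.lower(),
        # Slugs use hyphens, so compare against the slugified keyword.
        "URL slug": slugify(keyword) in draft.slug,
    }
    return [place for place, present in found.items() if not present]


draft = Draft(
    headline="7 Proven Ways to Reduce Customer Churn",
    first_paragraph="Customer churn compounds quietly.",
    subheadings=["Why customer churn happens", "What to measure"],
    meta_description="Seven ways to keep more subscribers.",
    slug="reduce-customer-churn",
)
print(missing_placements("customer churn", draft))  # ['meta description']
```

The check reports presence only, not frequency, so it gives no incentive to repeat the keyword.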

### On-Page SEO Checklist
- Title tag: under 60 characters, includes primary keyword
- Meta description: under 160 characters, includes primary keyword, compels click
- URL slug: short, descriptive, includes primary keyword
- H1: one per page, matches or closely reflects the title tag
- H2/H3: descriptive, include secondary keywords where natural
- Image alt text: descriptive, includes keyword where relevant
- Internal links: 2-3 links to related content on your site
- External links: 1-2 links to authoritative sources
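
The countable items on this checklist can be audited from a page's HTML. Below is a minimal sketch using Python's standard `html.parser`; the class name, function name, and `example.com` host are assumptions, and keyword relevance is left to the editor.

```python
from html.parser import HTMLParser
from urllib.parse import urlparse


class PageFacts(HTMLParser):
    """Hypothetical collector for the countable checklist items."""

    def __init__(self, site_host):
        super().__init__()
        self.site_host = site_host
        self.title, self.meta = "", ""
        self.h1_count = self.missing_alt = self.internal = self.external = 0
        self._in_title = False

    def handle_starttag(self, tag, attrs):
        attrs = dict(attrs)
        if tag == "title":
            self._in_title = True
        elif tag == "meta" and attrs.get("name") == "description":
            self.meta = attrs.get("content") or ""
        elif tag == "h1":
            self.h1_count += 1
        elif tag == "img" and attrs.get("alt") is None:
            self.missing_alt += 1  # alt="" is allowed for decorative images
        elif tag == "a":
            self._count_link(attrs.get("href") or "")

    def handle_endtag(self, tag):
        if tag == "title":
            self._in_title = False

    def handle_data(self, data):
        if self._in_title:
            self.title += data

    def _count_link(self, href):
        url = urlparse(href)
        # Skip empty links, same-page anchors, and schemes such as mailto.
        if not href or href.startswith("#") or url.scheme not in ("", "http", "https"):
            return
        if url.hostname in (None, self.site_host):
            self.internal += 1
        else:
            self.external += 1


def audit_page(html, site_host):
    """Return one message per checklist item the page misses."""
    page = PageFacts(site_host)
    page.feed(html)
    page.close()
    checks = [
        (0 < len(page.title.strip()) < 60, "title missing or too long"),
        (0 < len(page.meta) < 160, "meta description missing or too long"),
        (page.h1_count == 1, "page needs exactly one H1"),
        (page.missing_alt == 0, "image missing alt text"),
        (page.internal >= 2, "fewer than 2 internal links"),
        (page.external >= 1, "no external links"),
    ]
    return [message for passed, message in checks if not passed]


sample = """<title>Reduce Customer Churn</title>
<meta name="description" content="Seven ways to reduce customer churn.">
<h1>Reduce Customer Churn</h1><img src="chart.png">
<a href="/guide">Guide</a> <a href="https://example.com/pricing">Pricing</a>
<a href="https://example.org/report">Report</a>"""
print(audit_page(sample, "example.com"))  # ['image missing alt text']
```

The link counts include navigation and footer links, so on a full page they will overstate the links in the body copy.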

### Content-SEO Integration
- Aim for comprehensive coverage of the topic (search engines reward depth)
- Answer related questions (check "People Also Ask" for ideas)
- Update and refresh high-performing content regularly
- Structure content for featured snippets: definition paragraphs, numbered lists, tables

## Headline and Hook Formulas

### Headline Formulas
- **How to [achieve result] [without common obstacle]**: "How to Double Your Email Open Rates Without Sending More Emails"
- **[Number] [adjective] ways to [achieve result]**: "7 Proven Ways to Reduce Customer Churn"
- **Why [common belief] is wrong (and what to do instead)**: "Why More Content Is Not the Answer (And What to Do Instead)"
- **The [adjective] guide to [topic]**: "The Complete Guide to B2B Content Marketing"
- **[Do this], not [that]**: "Build a Community, Not Just an Audience"
- **What [impressive result] taught us about [topic]**: "What 10,000 A/B Tests Taught Us About Email Subject Lines"
- **[Topic]: what [audience] needs to know in [year]**: "SEO: What Marketers Need to Know in 2025"
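
Because these formulas are fill-in templates, a few of them can be sketched as format strings to produce first-pass headline options. The slot names and `headline_options` helper are assumptions for illustration, and the output still needs editing.

```python
from string import Formatter

# Three of the formulas, with hypothetical slot names.
FORMULAS = [
    "How to {result} Without {obstacle}",
    "{number} {adjective} Ways to {result}",
    "The {adjective} Guide to {topic}",
]


def headline_options(**slots):
    """Fill every formula whose slots were all supplied; skip the rest."""
    options = []
    for formula in FORMULAS:
        # Formatter().parse yields (literal, field_name, format_spec, conversion).
        needed = {name for _, name, _, _ in Formatter().parse(formula) if name}
        if needed.issubset(slots):
            options.append(formula.format(**slots))
    return options


print(headline_options(number=7, adjective="Proven", result="Reduce Customer Churn"))
# ['7 Proven Ways to Reduce Customer Churn']
```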

### Hook Formulas (Opening Lines)
- **Surprising statistic**: "73% of marketers say their biggest challenge is not budget — it is focus."
- **Contrarian statement**: "The best marketing campaigns start with saying no to most channels."
- **Question**: "When was the last time a marketing email actually changed what you bought?"
- **Scenario**: "Imagine launching a campaign and knowing, before it goes live, which messages will land."
- **Bold claim**: "Most landing pages lose half their visitors in the first three seconds." (illustrative; make only claims you can back up)
- **Story opening**: "Last quarter, our team was spending 20 hours a week on reporting. Here is what we did about it."

## Call-to-Action Best Practices

### CTA Principles
- Use action verbs: "Get", "Start", "Download", "Join", "Try", "See"
- Be specific about what happens next: "Start your free trial" is better than "Submit"
- Create urgency when genuine: "Join 500 teams already using this" or "Limited spots available"
- Reduce risk: "No credit card required", "Cancel anytime", "Free for 14 days"
- One primary CTA per page or email — too many choices reduce conversions

### CTA Examples by Context
- **Blog post**: "Read our complete guide to [topic]" / "Subscribe for weekly insights"
- **Landing page**: "Start free trial" / "Get a demo" / "See pricing"
- **Email**: "Read the full story" / "Claim your spot" / "Reply and tell us"
- **Social media**: "Drop a comment if you agree" / "Save this for later" / "Link in bio"
- **Case study**: "See how [product] can work for your team" / "Talk to our team"

### CTA Placement
- Above the fold on landing pages (do not make users scroll to act)
- After establishing value in emails (not in the first sentence)
- At the end of blog posts (after you have earned the reader's trust)
- Inline within content when contextually relevant (e.g., where you mention a related guide)
- At the bottom of long-form pages (repeat the primary CTA)
