---
name: draft-content
description: Draft blog posts, social media, email newsletters, landing pages, press releases, and case studies with channel-specific formatting and SEO recommendations. Use when writing any marketing content, when you need headline or subject line options, or when adapting a message for a specific platform, audience, and brand voice.
argument-hint: "<content type and topic>"
---

# Draft Content

> If you see unfamiliar placeholders or need to check which tools are connected, see [CONNECTORS.md](../../CONNECTORS.md).

Generate marketing content drafts tailored to a specific content type, audience, and brand voice.

## Trigger

User runs `/draft-content` or asks to draft, write, or create marketing content.

## Inputs

Gather the following from the user. If a required input is missing, ask for it before proceeding:

1. **Content type** — one of:
   - Blog post
   - Social media post (specify platform: LinkedIn, Twitter/X, Instagram, Facebook)
   - Email newsletter
   - Landing page copy
   - Press release
   - Case study

2. **Topic** — the subject or theme of the content

3. **Target audience** — who this content is for (role, industry, seniority, pain points)

4. **Key messages** — 2-4 main points or takeaways to communicate

5. **Tone** — e.g., authoritative, conversational, inspirational, technical, witty (optional if brand voice is configured)

6. **Length** — target word count or format constraint (e.g., "1000 words", "280 characters", "3 paragraphs")
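
The intake check above can be sketched in a few lines of Python. This is a minimal illustration: the field names, the `"social"` value, and the `missing_inputs` helper are hypothetical and not part of the skill.

```python
# Assumption: these field names are hypothetical labels for the inputs.
REQUIRED = ["content_type", "topic", "audience", "key_messages", "length"]


def missing_inputs(brief: dict, has_brand_voice: bool) -> list[str]:
    """Return the inputs to ask the user for before drafting (hypothetical helper)."""
    missing = [name for name in REQUIRED if not brief.get(name)]
    # Social posts also need a platform ("social" is an assumed value).
    if brief.get("content_type") == "social" and not brief.get("platform"):
        missing.append("platform")
    # Tone is optional only when a brand voice is configured.
    if not has_brand_voice and not brief.get("tone"):
        missing.append("tone")
    return missing


print(missing_inputs({"content_type": "social", "topic": "Launch"}, True))
# ['audience', 'key_messages', 'length', 'platform']
```

Collecting every gap at once makes it possible to ask a single follow-up question instead of several.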

## Brand Voice

- If the user has a brand voice configured in their local settings file, apply it automatically and tell the user it is being applied.
- If no brand voice is configured, ask: "Do you have brand voice guidelines you'd like me to follow? If not, I'll use a neutral professional tone."
- Apply the specified or default tone consistently throughout the draft.
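
One way to picture this fallback order is the sketch below. It takes the brand voice from the local settings file, if there is one, as a plain argument; the `resolve_voice` helper and the `ask` and `notify` callbacks are hypothetical.

```python
from typing import Callable, Optional

DEFAULT_TONE = "neutral professional"
QUESTION = (
    "Do you have brand voice guidelines you'd like me to follow? "
    "If not, I'll use a neutral professional tone."
)


def resolve_voice(
    configured_voice: Optional[str],
    ask: Callable[[str], str],
    notify: Callable[[str], None],
) -> str:
    """Pick the voice to apply to the whole draft (hypothetical helper)."""
    if configured_voice:
        notify("Applying your configured brand voice settings.")
        return configured_voice
    # In this sketch, an empty answer means the user has no guidelines.
    return ask(QUESTION).strip() or DEFAULT_TONE


print(resolve_voice(None, ask=lambda question: "", notify=print))
# neutral professional
```

Resolving the voice once, before drafting starts, helps keep the tone consistent across sections.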

## Content Generation by Type

### Blog Post
- Engaging headline (provide 2-3 options)
- Introduction with a hook (question, statistic, bold statement, or story)
- 3-5 organized sections with descriptive subheadings
- Supporting points, examples, or data references in each section
- Conclusion with a clear call to action
- SEO considerations: suggest a primary keyword, include it in the headline and first paragraph, and use related keywords in subheadings

### Social Media Post
- Platform-appropriate format and length
- Hook in the first line
- Hashtag suggestions (3-5 relevant hashtags)
- Call to action or engagement prompt
- Emoji usage appropriate to brand and platform
- If LinkedIn: professional framing, paragraph breaks for readability
- If Twitter/X: concise, punchy, within character limit
- If Instagram: visual-first language, story-driven, hashtag block
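
The countable parts of this list can be checked mechanically, as in this rough sketch. The `check_social_post` helper and the `"x"` platform value are hypothetical, the 280-character limit is an assumption, and `len()` only approximates how the platform counts links and emoji.

```python
# Assumption: a 280-character limit for Twitter/X; other platforms are not checked.
CHARACTER_LIMITS = {"x": 280}


def check_social_post(text: str, hashtags: list[str], platform: str) -> list[str]:
    """Return a list of problems found in a draft post (hypothetical helper)."""
    issues = []
    # The suggestion list should hold 3-5 hashtags.
    if not 3 <= len(hashtags) <= 5:
        issues.append(f"Suggest 3-5 hashtags (found {len(hashtags)})")
    # len() is an approximation of the platform's own character count.
    limit = CHARACTER_LIMITS.get(platform)
    if limit is not None and len(text) > limit:
        issues.append(f"Over the limit by {len(text) - limit} characters")
    return issues


print(check_social_post("Big news today.", ["#launch"], "x"))
# ['Suggest 3-5 hashtags (found 1)']
```

Qualities such as the strength of the hook or the fit of an emoji still need editorial judgment.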

### Email Newsletter
- Subject line (provide 2-3 options, noting how each might affect open rates)
- Preview text
- Greeting
- Body sections with clear hierarchy
- Call to action button text
- Sign-off
- Reminder to include an unsubscribe note

### Landing Page Copy
- Headline and subheadline
- Hero section copy
- Value propositions (3-4 benefit-driven bullets or sections)
- Social proof placeholder (suggest testimonial or stat placement)
- Primary and secondary CTAs
- FAQ section suggestions
- SEO: meta title and meta description suggestions

### Press Release
- Headline following press release conventions
- Dateline (location and date)
- Lead paragraph (who, what, when, where, why)
- Supporting quote placeholders, with guidance on what each quote should cover
- Company boilerplate placeholder
- Media contact placeholder
- Standard press release formatting

### Case Study
- Title emphasizing the result
- Customer overview (industry, size, challenge)
- Challenge section
- Solution section (what was implemented)
- Results section with metrics (ask the user for the data)
- Customer quote placeholder
- Call to action

## SEO Considerations (for web content)

For blog posts, landing pages, and other web-facing content:
- Suggest a primary keyword based on the topic
- Recommend keyword placement: headline, first paragraph, subheadings, meta description
- Suggest internal and external linking opportunities
- Recommend a meta description (under 160 characters)
- Note image alt text opportunities
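
The keyword placement and length recommendations above lend themselves to a quick check. This is a minimal sketch: `check_seo` and its parameters are hypothetical, it uses a plain case-insensitive substring match, and it assumes one matching subheading is enough.

```python
def check_seo(
    keyword: str,
    headline: str,
    first_paragraph: str,
    subheadings: list[str],
    meta_description: str,
) -> list[str]:
    """Return SEO issues for a web-facing draft (hypothetical helper)."""
    kw = keyword.lower()
    found = {
        "headline": kw in headline.lower(),
        "first paragraph": kw in first_paragraph.lower(),
        # Assumption: the keyword needs to appear in at least one subheading.
        "subheadings": any(kw in sub.lower() for sub in subheadings),
        "meta description": kw in meta_description.lower(),
    }
    issues = [f"Keyword missing from {place}" for place, ok in found.items() if not ok]
    # "Under 160 characters" means 159 is the longest allowed length.
    if len(meta_description) >= 160:
        issues.append("Meta description must be under 160 characters")
    return issues


print(check_seo(
    keyword="remote onboarding",
    headline="Remote Onboarding That Works",
    first_paragraph="Remote onboarding starts before day one.",
    subheadings=["Before day one", "The first week"],
    meta_description="A practical guide to remote onboarding.",
))
# ['Keyword missing from subheadings']
```

A substring match misses plurals and related keywords, so treat the results as prompts for review rather than hard failures.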

## Output

Present the draft with clear formatting. After the draft, include:
- A brief note on which brand voice and tone were applied
- Any SEO recommendations (for web content)
- Suggestions for next steps (e.g., "Review with your team", "Add customer quotes", "Pair with a visual")

Ask: "Would you like me to revise any section, adjust the tone, or create a variation for a different channel?"
