---
name: email-sequence
description: Design and draft multi-email sequences with full copy, timing, branching logic, exit conditions, and performance benchmarks. Use when building onboarding, lead nurture, re-engagement, win-back, or product launch flows, when you need a complete drip campaign with A/B test suggestions, or when mapping a sequence end-to-end with a flow diagram.
argument-hint: "[sequence type]"
---

# Email Sequence

> If you see unfamiliar placeholders or need to check which tools are connected, see [CONNECTORS.md](../../CONNECTORS.md).

Design and draft complete email sequences with full copy, timing, branching logic, and performance benchmarks for any lifecycle or campaign use case.

## Trigger

User runs `/email-sequence` or asks to create, design, build, or draft an email sequence, drip campaign, nurture flow, or onboarding series.

## Inputs

Gather the following from the user. If an input not marked optional is missing, ask for it before proceeding:

1. **Sequence type** — one of:
   - Onboarding
   - Lead nurture
   - Re-engagement
   - Product launch
   - Event follow-up
   - Upgrade/upsell
   - Win-back
   - Educational drip

2. **Goal** — what the sequence should achieve (e.g., activate new users, convert leads to customers, reduce churn, drive event attendance, upsell to a higher tier)

3. **Audience** — who receives this sequence, what stage they are at, and any relevant segmentation details (role, industry, behavior triggers, lifecycle stage)

4. **Number of emails** (optional) — if not specified, recommend a count based on the sequence type using the templates in the Sequence Type Templates section below

5. **Timing/cadence preferences** (optional) — desired spacing between emails (e.g., "every 3 days", "weekly", "aggressive first week then taper off")

6. **Brand voice** — if configured in local settings, apply automatically and inform the user. If not configured, ask: "Do you have brand voice guidelines I should follow? If not, I'll use a clear, conversational professional tone."

7. **Additional context** (optional):
   - Specific offers, discounts, or incentives to include
   - CTAs or landing pages to link to
   - Content assets available (blog posts, case studies, videos, guides)
   - Product features to highlight
   - Competitor differentiators to reference

## Process

### 1. Sequence Strategy

Before drafting any emails, define the overall sequence architecture:

- **Narrative arc** — what story does this sequence tell across all emails? What is the emotional and logical progression from first email to last?
- **Journey mapping** — map each email to a stage of the buyer or user journey (awareness, consideration, decision, activation, expansion)
- **Escalation logic** — how does the intensity, urgency, or value of each email build on the previous one?
- **Success definition** — what specific action signals that the sequence has done its job and the recipient should exit?

### 2. Individual Email Design

For each email in the sequence, produce:

#### Subject Line
- Provide 2-3 options per email
- Vary approaches: curiosity, benefit-driven, urgency, personalization, question-based
- Keep under 50 characters where possible; note any option likely to be truncated in a mobile inbox preview

#### Preview Text
- 40-90 characters that complement (not repeat) the subject line
- Add context or intrigue that makes the recipient more likely to open
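
The subject line and preview text limits above can be checked mechanically. This is a minimal sketch: the length limits come from the guidelines, while the function name `check_header`, the sample copy, and the verbatim-substring test for repetition are illustrative assumptions.

```python
SUBJECT_MAX = 50                   # subject lines should stay under 50 characters
PREVIEW_MIN, PREVIEW_MAX = 40, 90  # preview text range from the guidelines


def check_header(subject: str, preview: str) -> list[str]:
    """Hypothetical helper: return warnings for a subject/preview pair."""
    warnings = []
    if len(subject) >= SUBJECT_MAX:
        warnings.append("subject is 50 characters or longer")
    if not PREVIEW_MIN <= len(preview) <= PREVIEW_MAX:
        warnings.append("preview text is outside 40-90 characters")
    # Assumption: "repeats" means the subject appears verbatim, ignoring case.
    if subject.casefold() in preview.casefold():
        warnings.append("preview text repeats the subject line")
    return warnings


# Made-up sample copy that satisfies all three checks.
print(check_header(
    "Your first win in 5 minutes",
    "One small setup step unlocks the rest of your workspace.",
))  # prints []
```

The substring test only catches exact repetition, so paraphrased repeats still need a read-through.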

#### Email Purpose
- One sentence explaining why this email exists and what it moves the recipient toward

#### Body Copy
- Full draft ready to use
- Clear hierarchy: hook, body, CTA
- Short paragraphs (2-3 sentences max)
- Scannable formatting with bold key phrases where appropriate
- Personalization tokens where relevant (e.g., first name, company name, product used)
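
Personalization tokens read badly when the data is missing ("Hi ,"), so it can help to plan a fallback for each one. The sketch below assumes a `{{token}}` syntax, the field names `first_name` and `company_name`, and the fallback wording; real platforms have their own token syntax and default-value features.

```python
import re

# Assumed token syntax: {{field_name}}. Adapt it to the sending platform.
TOKEN = re.compile(r"\{\{\s*(\w+)\s*\}\}")

# Hypothetical fallback wording used when a contact field is missing or empty.
FALLBACKS = {"first_name": "there", "company_name": "your team"}


def personalize(body: str, contact: dict[str, str]) -> str:
    """Hypothetical helper: fill tokens from the contact, then from fallbacks."""
    def fill(match: re.Match) -> str:
        name = match.group(1)
        value = contact.get(name) or FALLBACKS.get(name)
        if value is None:
            # Fail loudly rather than send copy with a blank or raw token.
            raise KeyError(f"no value or fallback for token: {name}")
        return value

    return TOKEN.sub(fill, body)


draft = "Hi {{first_name}}, here is a quick win for {{company_name}}."
print(personalize(draft, {"company_name": "Acme"}))
# prints: Hi there, here is a quick win for Acme.
```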

#### Primary CTA
- Button text and destination
- One primary CTA per email (secondary CTA only if appropriate for the sequence stage)

#### Timing
- Days after the trigger event or after the previous email
- Note whether timing should adjust based on engagement (e.g., "send sooner if they opened but did not click")
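
One way to make engagement-based timing concrete is to compute each send date from the previous one. In this sketch, the function name and the choice of "one day sooner, never less than a one-day gap" are assumptions for illustration.

```python
from datetime import date, timedelta


def next_send_date(previous_send: date, delay_days: int,
                   opened: bool, clicked: bool) -> date:
    """Hypothetical helper: schedule an email relative to the previous one."""
    # Assumption: "sooner" means one day earlier, keeping at least a one-day gap.
    if opened and not clicked and delay_days > 1:
        delay_days -= 1
    return previous_send + timedelta(days=delay_days)


print(next_send_date(date(2025, 3, 3), 3, opened=True, clicked=False))   # prints 2025-03-05
print(next_send_date(date(2025, 3, 3), 3, opened=False, clicked=False))  # prints 2025-03-06
```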

#### Segment/Condition Notes
- Who receives this email vs. who skips it
- Any behavioral or attribute-based conditions (e.g., "only send to users who have not completed setup")
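
The per-email elements above can be pictured as one record whose condition decides who receives the email. This is a rough sketch; the class `EmailSpec`, its field names, the `setup_complete` attribute, the URL, and the sample copy are all hypothetical.

```python
from dataclasses import dataclass
from typing import Callable


@dataclass
class EmailSpec:
    """Hypothetical record holding everything produced for one email."""
    subject_options: list[str]
    preview_text: str
    purpose: str
    body: str
    cta_text: str
    cta_url: str
    delay_days: int
    condition: Callable[[dict], bool]  # True means send, False means skip


setup_nudge = EmailSpec(
    subject_options=["Finish setup in 5 minutes", "One step left"],
    preview_text="Pick up where you left off and see your first results.",
    purpose="Move users who stalled during setup toward activation.",
    body="...",
    cta_text="Finish setup",
    cta_url="https://example.com/setup",  # placeholder URL
    delay_days=3,
    # Assumed attribute: only send to users who have not completed setup.
    condition=lambda contact: not contact["setup_complete"],
)

contacts = [{"id": 1, "setup_complete": True}, {"id": 2, "setup_complete": False}]
recipients = [c["id"] for c in contacts if setup_nudge.condition(c)]
print(recipients)  # prints [2]
```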

### 3. Sequence Logic

Define the flow control for the sequence:

- **Branching conditions** — alternate paths based on engagement. For example:
  - "If opened email 2 but did not click CTA, send email 2b (softer re-ask) instead of email 3"
  - "If clicked CTA in email 1, skip email 2 and go directly to email 3"
- **Exit conditions** — when a recipient converts (completes the desired action), remove them from the sequence. Define what "conversion" means for this sequence.
- **Re-entry rules** — can someone re-enter the sequence? Under what conditions? (e.g., "if a user churns again 90 days later, re-enter the win-back sequence")
- **Suppression rules** — do not send if the recipient is already in another active sequence, has unsubscribed from marketing, or has contacted support in the last 48 hours
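
These rules interact, so the order in which they are evaluated matters. A minimal sketch, assuming a three-email sequence in which email 2b replaces email 3 and exits are checked before suppressions and branches; the `Recipient` fields and function names are hypothetical, while the 48-hour and 90-day windows come from the examples above.

```python
from dataclasses import dataclass
from datetime import datetime, timedelta
from typing import Optional


@dataclass
class Recipient:
    """Hypothetical state tracked for one person in the sequence."""
    last_sent: str                 # "1", "2", "2b", or "3"
    opened: bool = False           # opened the last email sent
    clicked: bool = False          # clicked the CTA in the last email sent
    converted: bool = False
    unsubscribed: bool = False
    in_other_sequence: bool = False
    last_support_contact: Optional[datetime] = None


def next_step(r: Recipient, now: datetime) -> str:
    """Return the next email id, "suppress", or "exit"."""
    # Exit condition: a converted recipient leaves the sequence.
    if r.converted:
        return "exit"
    # Suppression rules: do not send right now.
    recent_support = (r.last_support_contact is not None
                      and now - r.last_support_contact < timedelta(hours=48))
    if r.unsubscribed or r.in_other_sequence or recent_support:
        return "suppress"
    # Branching conditions.
    if r.last_sent == "1":
        return "3" if r.clicked else "2"  # a click in email 1 skips email 2
    if r.last_sent == "2":
        return "2b" if r.opened and not r.clicked else "3"
    return "exit"  # assumption: the sequence ends after email 2b or email 3


def can_reenter(churned_again: bool, exited_at: datetime, now: datetime) -> bool:
    """Re-entry rule: churned again at least 90 days after leaving."""
    return churned_again and now - exited_at >= timedelta(days=90)


print(next_step(Recipient("2", opened=True), datetime(2025, 3, 10)))  # prints 2b
```

Checking the exit first means a converted recipient is removed outright instead of sitting in a suppressed state.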

### 4. Performance Benchmarks

Provide expected benchmarks based on the sequence type so the user can set targets:

| Metric | Onboarding | Lead Nurture | Re-engagement | Win-back |
|--------|-----------|--------------|---------------|----------|
| Open rate | 50-70% | 20-30% | 15-25% | 15-20% |
| Click-through rate | 10-20% | 3-7% | 2-5% | 2-4% |
| Conversion rate | 15-30% | 2-5% | 3-8% | 1-3% |
| Unsubscribe rate | <0.5% | <0.5% | 1-2% | 1-3% |

Adjust benchmarks based on industry and audience if the user has provided that context.
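
Comparing results against the table is simple arithmetic once a denominator is chosen. This sketch uses the Onboarding column and assumes every rate is computed over delivered emails, which may differ from how a given platform defines them; the function name and the counts are made up.

```python
# Onboarding column of the table, in percent; "<0.5%" is treated as 0-0.5.
ONBOARDING = {
    "open": (50, 70),
    "click": (10, 20),
    "conversion": (15, 30),
    "unsubscribe": (0, 0.5),
}


def compare_to_benchmark(counts: dict[str, int], delivered: int,
                         benchmark: dict[str, tuple[float, float]]) -> dict[str, str]:
    """Hypothetical helper: label each rate as below, within, or above its range."""
    result = {}
    for metric, (low, high) in benchmark.items():
        rate = 100 * counts[metric] / delivered  # assumed denominator: delivered
        result[metric] = "below" if rate < low else "above" if rate > high else "within"
    return result


# Made-up counts: 55% open, 8% click, 20% conversion, 0.7% unsubscribe.
counts = {"open": 1100, "click": 160, "conversion": 400, "unsubscribe": 14}
print(compare_to_benchmark(counts, 2000, ONBOARDING))
# prints {'open': 'within', 'click': 'below', 'conversion': 'within', 'unsubscribe': 'above'}
```

"Above" is good news for opens, clicks, and conversions, but a warning sign for unsubscribes.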

## Sequence Type Templates

Use these as starting frameworks. Adapt length and content based on the user's goal and audience.

**Onboarding (5-7 emails over 14-21 days):**
Welcome and set expectations -- Quick win to demonstrate value -- Core feature deep dive -- Advanced feature or integration -- Social proof and community -- Check-in and feedback request -- Upgrade prompt or next steps

**Lead Nurture (4-6 emails over 3-4 weeks):**
Value-first educational content -- Pain point identification -- Solution positioning with proof -- Social proof and results -- Soft CTA (trial, demo, resource) -- Direct CTA (buy, book, sign up)

**Re-engagement (3-4 emails over 10-14 days):**
"We miss you" with a compelling reason to return -- Value reminder highlighting what they are missing -- Incentive or exclusive offer -- Last chance with clear deadline

**Win-back (3-5 emails over 30 days):**
Friendly check-in asking what went wrong -- What is new since they left -- Special offer or incentive to return -- Feedback request (even if they do not come back) -- Final goodbye with door open

**Product Launch (4-6 emails over 2-3 weeks):**
Teaser or pre-announcement -- Launch announcement with full details -- Feature spotlight or use case -- Social proof and early results -- Limited-time offer or bonus -- Last chance or reminder

**Event Follow-up (3-4 emails over 7-10 days):**
Thank you with key takeaways or recordings -- Resource roundup from the event -- Related offer or next step -- Feedback survey

**Upgrade/Upsell (3-5 emails over 2-3 weeks):**
Usage milestone or success celebration -- Feature gap or limitation they are hitting -- Upgrade benefits with proof -- Limited-time incentive -- Direct comparison of plans

**Educational Drip (5-8 emails over 4-6 weeks):**
Introduction and what they will learn -- Lesson 1: foundational concept -- Lesson 2: intermediate concept -- Lesson 3: advanced concept -- Practical application or exercise -- Resource roundup -- Graduation and next steps
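
When the user gives no cadence preference, a template's email count and duration can be turned into a first-draft schedule. This sketch assumes even spacing starting on day 0, which is only one reasonable default; the function name `send_days` is hypothetical.

```python
def send_days(count: int, span_days: int) -> list[int]:
    """Hypothetical helper: spread emails evenly from day 0 to span_days."""
    if count == 1:
        return [0]
    # Integer division rounds each offset down to a whole day.
    return [i * span_days // (count - 1) for i in range(count)]


print(send_days(5, 14))  # onboarding, short version: prints [0, 3, 7, 10, 14]
print(send_days(4, 30))  # win-back: prints [0, 10, 20, 30]
```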

## Tool Integration

### If ~~email marketing is connected (e.g., Klaviyo, Mailchimp, Customer.io)
- Explain how to set up the sequence as a flow or automation in the platform
- Note any platform-specific features to use (e.g., smart send time, conditional splits, A/B testing)
- Map the branching logic to the platform's visual flow builder concepts

### If ~~marketing automation or ~~CRM is connected (e.g., HubSpot, Marketo)
- Use lead scoring data to inform segmentation and exit conditions
- Use lifecycle stage data to tailor messaging per segment
- Note how to set enrollment triggers based on CRM properties or list membership
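
To show how lead score, lifecycle stage, and list membership might combine into enrollment and exit rules, here is a platform-neutral sketch for a lead nurture sequence. The property names, the list name, and the score threshold of 80 are assumptions and do not reflect the HubSpot or Marketo APIs.

```python
SALES_READY_SCORE = 80  # assumed threshold; use the value defined in the CRM


def should_enroll(contact: dict, target_list: str) -> bool:
    """Hypothetical trigger: a lead on the target list who is not yet sales-ready."""
    return (contact["lifecycle_stage"] == "lead"
            and target_list in contact["lists"]
            and contact["lead_score"] < SALES_READY_SCORE)


def should_exit(contact: dict) -> bool:
    """Hypothetical exit: the contact became a customer or crossed the threshold."""
    return (contact["lifecycle_stage"] == "customer"
            or contact["lead_score"] >= SALES_READY_SCORE)


# Made-up contact record with assumed property names.
lead = {"lifecycle_stage": "lead", "lists": ["webinar-signups"], "lead_score": 35}
print(should_enroll(lead, "webinar-signups"), should_exit(lead))  # prints True False
```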

### If no tools are connected
- Deliver all email content in copy-paste-ready format
- Include a setup checklist the user can follow in any email platform:
  1. Create the automation or flow
  2. Set the enrollment trigger
  3. Add each email with the specified delays
  4. Configure branching and exit conditions
  5. Set up tracking for the recommended metrics

## Output

Present the complete sequence with the following sections:

### Sequence Overview Table

| # | Subject Line | Purpose | Timing | Primary CTA | Condition |
|---|-------------|---------|--------|-------------|-----------|

### Full Email Drafts
Each email with subject line options, preview text, purpose, body copy, CTA, timing, and segment notes.

### Sequence Flow Diagram
A text-based diagram showing the email flow, branching paths, and exit points. Use a clear format such as:

```
[Trigger] --> Email 1 (Day 0)
                |
          Opened? --Yes--> Email 2 (Day 3)
                |              |
                No        Clicked CTA? --Yes--> [EXIT: Converted]
                |              |
                v              No
          Email 1b (Day 2)     |
                |              v
                +--------> Email 3 (Day 7)
                               |
                               v
                          Email 4 (Day 10)
                               |
                          [EXIT: Sequence complete]
```
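
Tracing every path through a diagram is a quick way to confirm that each branch reaches an exit. The sketch below mirrors the example diagram; the function name `trace_path` and its parameters are hypothetical, and it assumes conversion is only checked after Email 2, as drawn.

```python
def trace_path(opened_email_1: bool, clicked_email_2: bool) -> tuple[list[tuple[str, int]], str]:
    """Hypothetical helper: return (email, day) pairs sent and the exit reached."""
    path = [("Email 1", 0)]
    if opened_email_1:
        path.append(("Email 2", 3))
        if clicked_email_2:
            return path, "Converted"
    else:
        path.append(("Email 1b", 2))
    # Non-openers and non-clickers rejoin at Email 3.
    path += [("Email 3", 7), ("Email 4", 10)]
    return path, "Sequence complete"


# Walk the three distinct paths in the diagram.
for opened, clicked in [(True, True), (True, False), (False, False)]:
    print(trace_path(opened, clicked))
```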

### Branching Logic Notes
Summary of all conditions, exits, and suppressions in a reference list.

### A/B Test Suggestions
- 2-3 recommended A/B tests (subject lines, CTA text, send time, email length)
- For each test: what to vary, how to split the audience, and how to determine the winner
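
One possible way to split the audience and judge a winner is a hash-based 50/50 assignment followed by a pooled two-proportion z-test. Both techniques, the function names, the 0.05 threshold, and the counts are assumptions for illustration; many email platforms handle this step themselves.

```python
import hashlib
from math import erfc, sqrt


def assign_variant(contact_id: str, test_name: str) -> str:
    """Hypothetical helper: stable, roughly even A/B split per contact and test."""
    digest = hashlib.sha256(f"{test_name}:{contact_id}".encode()).digest()
    return "A" if digest[0] % 2 == 0 else "B"


def two_proportion_p_value(hits_a: int, n_a: int, hits_b: int, n_b: int) -> float:
    """Two-sided p-value from a pooled two-proportion z-test."""
    pooled = (hits_a + hits_b) / (n_a + n_b)
    std_error = sqrt(pooled * (1 - pooled) * (1 / n_a + 1 / n_b))
    if std_error == 0:
        return 1.0  # both rates are 0% or both are 100%
    z = (hits_a / n_a - hits_b / n_b) / std_error
    return erfc(abs(z) / sqrt(2))  # two-sided standard normal tail probability


# Made-up results: 5% vs. 7% click-through on 2,000 recipients each.
print(two_proportion_p_value(100, 2000, 140, 2000) < 0.05)  # prints True
```

Hashing the contact ID keeps each recipient in the same variant if the flow is re-evaluated. The z-test relies on a normal approximation, so it is unreliable for very small segments.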

### Metrics to Track
- Primary conversion metric for the sequence
- Per-email metrics: open rate, CTR, unsubscribe rate
- Sequence-level metrics: overall conversion rate, time to conversion, drop-off points
- Recommended review cadence (e.g., "Review performance weekly for the first month, then monthly")
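
The sequence-level metrics could be computed along these lines. This sketch assumes time to conversion is summarized by its median and that a drop-off point is the largest relative fall in opens between consecutive emails; those definitions, the function name, and the sample numbers are illustrative.

```python
from statistics import median


def sequence_metrics(enrolled: int, days_to_convert: list[int],
                     opens_per_email: list[int]) -> dict:
    """Hypothetical helper: needs at least one conversion and two emails with opens."""
    # Relative fall in opens from each email to the next.
    drops = [(prev - cur) / prev
             for prev, cur in zip(opens_per_email, opens_per_email[1:])]
    return {
        "conversion_rate": len(days_to_convert) / enrolled,
        "median_days_to_convert": median(days_to_convert),
        # drops[0] describes email 2, so add 2 to get the email number.
        "largest_drop_at_email": drops.index(max(drops)) + 2,
    }


# Made-up data: 50 enrolled, 5 conversions, opens for four emails.
print(sequence_metrics(50, [2, 4, 4, 9, 12], [40, 36, 18, 15]))
# prints {'conversion_rate': 0.1, 'median_days_to_convert': 4, 'largest_drop_at_email': 3}
```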

## After the Sequence

Ask: "Would you like me to:
- Revise the copy or tone for any specific email?
- Add a branching path for a specific scenario?
- Create a variation of this sequence for a different audience segment?
- Draft the A/B test variants for the subject lines?
- Build a companion sequence (e.g., a post-purchase follow-up after this lead nurture converts)?"
