---
name: performance-report
description: Build a marketing performance report with key metrics, trend analysis, wins and misses, and prioritized optimization recommendations. Use when wrapping a campaign, when preparing weekly, monthly, or quarterly channel summaries for stakeholders, or when you need data translated into an executive summary with next-period priorities.
argument-hint: "<time period or campaign>"
---

# Performance Report

> If you see unfamiliar placeholders or need to check which tools are connected, see [CONNECTORS.md](../../CONNECTORS.md).

Generate a marketing performance report with key metrics, trend analysis, insights, and optimization recommendations.

## Trigger

User runs `/performance-report` or asks for a marketing report, performance analysis, campaign results, or metrics summary.

## Inputs

1. **Report type** — determine which type of report the user needs:
   - **Campaign report** — performance of a specific campaign
   - **Channel report** — performance across a specific channel (email, social, paid, SEO, etc.)
   - **Content performance** — how content pieces are performing
   - **Overall marketing report** — cross-channel summary (weekly, monthly, quarterly)
   - **Custom** — user-defined scope

2. **Time period** — the reporting window (last week, last month, last quarter, custom date range)

3. **Data source**:
   - If ~~marketing analytics is connected: discover which accounts and platforms are available, then pull performance data automatically
   - If ~~product analytics is connected: pull performance data automatically
   - If neither is connected: ask the user to provide metrics. Prompt with: "Please paste or share your performance data. I can work with spreadsheets, CSV data, dashboard screenshots described in text, or just the key numbers."

4. **Comparison period** (optional) — prior period or year-over-year for trend context

5. **Stakeholder audience** (optional) — who will read this report (executive summary style vs. detailed analyst view)

## Report Structure

### 1. Executive Summary
- 2-3 sentence overview of performance in the period
- Headline metric with trend direction (up/down/flat vs. prior period)
- One key win and one area of concern

### 2. Key Metrics Dashboard

Present core metrics in a summary table:

| Metric | This Period | Prior Period | Change | Target | Status |
|--------|------------|--------------|--------|--------|--------|

Status indicators:
- On track (meeting or beating target)
- At risk (missing target, but within an acceptable range)
- Off track (missing target by a significant margin)
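
The Change and Status columns can be filled in mechanically. This is a minimal sketch, assuming a 10% tolerance for "At risk" (a placeholder, so confirm the acceptable range with the user). The function names and sample values are hypothetical.

```python
def pct_change(current, prior):
    """Relative change vs. the prior period, or None when prior is zero."""
    if prior == 0:
        return None
    return (current - prior) / prior


def status(actual, target, tolerance=0.10, lower_is_better=False):
    """Map a metric to a status label. Expects a positive target.

    Assumption: a miss of up to 10% of target counts as "At risk".
    """
    # For cost metrics such as CPA, overshooting the target is the miss.
    miss = (actual - target) if lower_is_better else (target - actual)
    if miss <= 0:
        return "On track"
    return "At risk" if miss / target <= tolerance else "Off track"


# Hypothetical values
print(status(950, 1000))                     # At risk
print(status(60, 50, lower_is_better=True))  # Off track
```

The `lower_is_better` flag matters for CPA, CPC, and unsubscribe rate, where a number under target is good news.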

#### Metrics by Report Type

**Campaign Report:**
- Impressions and reach
- Click-through rate (CTR)
- Conversion rate
- Cost per acquisition (CPA)
- Return on ad spend (ROAS) or ROI
- Total conversions/signups/leads

**Channel Report (Email):**
- Emails sent, delivered, bounced
- Open rate
- Click-through rate
- Unsubscribe rate
- Conversion rate

**Channel Report (Social):**
- Impressions and reach
- Engagement rate (likes, comments, shares)
- Follower growth
- Click-through rate
- Top-performing posts

**Channel Report (Paid):**
- Spend
- Impressions and clicks
- CTR
- CPC and CPM
- Conversions and CPA
- ROAS

**Channel Report (SEO/Organic):**
- Organic sessions
- Keyword rankings (movement)
- Pages indexed
- Backlinks acquired
- Top-performing pages

**Content Performance:**
- Pageviews and unique visitors
- Time on page
- Bounce rate
- Social shares
- Conversions attributed to content
- Top and bottom performers

**Overall Marketing Report:**
- Total leads generated
- Marketing qualified leads (MQLs)
- Pipeline contribution
- Customer acquisition cost (CAC)
- Channel-by-channel summary

### 3. Trend Analysis
- Performance trend over the period (week-over-week or month-over-month)
- Notable inflection points and their likely causes
- Seasonal or cyclical patterns observed
- Comparison to benchmarks or targets

### 4. What Worked
- Top 3-5 wins with specific data
- Why these performed well (hypothesis)
- How to replicate or scale

### 5. What Needs Improvement
- Bottom 3-5 performers with specific data
- Hypotheses for underperformance
- Recommended fixes

### 6. Insights and Observations
- Patterns in the data that are not obvious from the metrics alone
- Audience behavior insights
- Content or creative themes that resonated
- External factors that may have influenced performance (seasonality, news, competitive moves)

### 7. Recommendations
For each recommendation:
- What to do
- Why (linked to a specific insight from the data)
- Expected impact (high, medium, low)
- Effort to implement (high, medium, low)
- Priority (immediate, next sprint, next quarter)

Prioritize recommendations in a 2x2 matrix format:

| | Low Effort | High Effort |
|---|---|---|
| **High Impact** | Do first | Plan for next sprint |
| **Low Impact** | Do if time allows | Deprioritize |
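
Impact and effort are rated on three levels while the matrix has two, so medium ratings need a rule. One possible sketch, assuming conservative rounding (medium impact counts as low, medium effort counts as high). The `quadrant` helper is hypothetical.

```python
# Keys are (impact, effort), values are the matrix cells.
QUADRANTS = {
    ("high", "low"): "Do first",
    ("high", "high"): "Plan for next sprint",
    ("low", "low"): "Do if time allows",
    ("low", "high"): "Deprioritize",
}


def quadrant(impact, effort):
    """Place a recommendation rated high/medium/low on both axes."""
    # Assumption: medium rounds toward the less favorable side.
    impact = "high" if impact == "high" else "low"
    effort = "low" if effort == "low" else "high"
    return QUADRANTS[(impact, effort)]


print(quadrant("high", "low"))     # Do first
print(quadrant("high", "medium"))  # Plan for next sprint
```

Conservative rounding keeps "Do first" short, at the cost of sending medium/medium items to "Deprioritize", so those may deserve a manual look.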

### 8. Next Period Focus
- Top 3 priorities for the upcoming period
- Tests or experiments to run
- Targets for key metrics

## Metric Definitions and Benchmarks

### Email Marketing

| Metric | Definition | Benchmark Range | What It Tells You |
|--------|-----------|----------------|-------------------|
| Delivery rate | Emails delivered / emails sent | 95-99% | List health and sender reputation |
| Open rate | Unique opens / emails delivered | 15-30% | Subject line and sender effectiveness |
| Click-through rate (CTR) | Unique clicks / emails delivered | 2-5% | Content relevance and CTA effectiveness |
| Click-to-open rate (CTOR) | Unique clicks / unique opens | 10-20% | Email content quality (for those who opened) |
| Unsubscribe rate | Unsubscribes / emails delivered | <0.5% | Content-audience fit and frequency tolerance |
| Bounce rate | Bounces / emails sent | <2% | List quality and data hygiene |
| Conversion rate | Conversions / emails delivered | 1-5% | End-to-end email effectiveness |
| Revenue per email | Total revenue / emails sent | Varies | Direct revenue attribution |
| List growth rate | (New subscribers - unsubscribes) / total list | 2-5% monthly | Audience building health |
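
These rates use four different denominators (sent, delivered, unique opens, total list), which are easy to mix up. A minimal sketch, assuming delivered equals sent minus bounced. The function name and campaign numbers are hypothetical.

```python
def email_metrics(sent, bounced, unique_opens, unique_clicks, unsubscribes, conversions):
    """Compute email rates as fractions, using the denominators in the table."""
    delivered = sent - bounced  # assumption: every non-bounced email was delivered
    return {
        "delivery_rate": delivered / sent,
        "bounce_rate": bounced / sent,
        "open_rate": unique_opens / delivered,
        "ctr": unique_clicks / delivered,
        "ctor": unique_clicks / unique_opens,
        "unsubscribe_rate": unsubscribes / delivered,
        "conversion_rate": conversions / delivered,
    }


# Hypothetical campaign
m = email_metrics(10_000, 200, 2_450, 294, 20, 98)
print(f"{m['open_rate']:.1%} {m['ctr']:.1%} {m['ctor']:.1%}")  # 25.0% 3.0% 12.0%
```

By these definitions CTR equals open rate times CTOR, so a CTR drop can be traced to either the subject line (opens) or the email body (CTOR).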

### Social Media

| Metric | Definition | What It Tells You |
|--------|-----------|-------------------|
| Impressions | Number of times content was displayed | Content distribution and reach |
| Reach | Number of unique users who saw content | Audience breadth |
| Engagement rate | (Likes + comments + shares) / reach | Content resonance |
| Click-through rate | Link clicks / impressions | Traffic driving effectiveness |
| Follower growth rate | Net new followers / total followers per period | Audience building |
| Share/Repost rate | Shares / reach | Content virality and advocacy |
| Video view rate | Views / impressions | Video content hook effectiveness |
| Video completion rate | Completed views / total views | Video content quality and length fit |
| Social share of voice | Your mentions / total category mentions | Brand visibility vs. competitors |
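
When rolling engagement rate up across posts, averaging the per-post rates and pooling the raw counts give different answers. A minimal sketch with hypothetical posts and field names, assuming summed per-post reach is an acceptable denominator even though it counts a user once per post seen.

```python
def engagements(post):
    """Likes + comments + shares for one post."""
    return post["likes"] + post["comments"] + post["shares"]


def averaged_rate(posts):
    """Mean of per-post rates: every post counts equally."""
    return sum(engagements(p) / p["reach"] for p in posts) / len(posts)


def pooled_rate(posts):
    """Total engagements / total reach: larger posts count more."""
    # Assumption: reach is summed without deduplicating users across posts.
    return sum(engagements(p) for p in posts) / sum(p["reach"] for p in posts)


# Hypothetical posts
posts = [
    {"likes": 90, "comments": 6, "shares": 4, "reach": 1_000},
    {"likes": 150, "comments": 30, "shares": 20, "reach": 9_000},
]
print(f"{averaged_rate(posts):.1%}")  # 6.1%
print(f"{pooled_rate(posts):.1%}")    # 3.0%
```

Either can be reported, as long as the same method is used for both periods being compared.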

### Paid Advertising (Search and Social)

| Metric | Definition | What It Tells You |
|--------|-----------|-------------------|
| Impressions | Times ad was shown | Budget utilization and targeting breadth |
| Click-through rate (CTR) | Clicks / impressions | Ad creative and targeting relevance |
| Cost per click (CPC) | Total spend / clicks | Cost efficiency of traffic generation |
| Cost per mille (CPM) | (Total spend / impressions) × 1,000 | Awareness cost efficiency |
| Conversion rate | Conversions / clicks | Landing page and offer effectiveness |
| Cost per acquisition (CPA) | Total spend / conversions | Full-funnel cost efficiency |
| Return on ad spend (ROAS) | Revenue / ad spend | Revenue generation efficiency |
| Quality Score (search) | Google's relevance rating (1-10) | Ad-keyword-landing page alignment |
| Frequency | Impressions / reach (average times a user sees the ad) | Ad fatigue risk |
| View-through conversions | Conversions from users who saw but did not click | Display/awareness campaign influence |
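
The ratio metrics in this table all derive from five raw inputs. A minimal sketch, assuming non-zero counts and click-based conversions only (no view-through). The function name and figures are hypothetical.

```python
def paid_metrics(spend, impressions, clicks, conversions, revenue):
    """Derive paid ratios. Assumes all denominators are non-zero."""
    return {
        "ctr": clicks / impressions,
        "cpc": spend / clicks,
        "cpm": spend * 1_000 / impressions,
        "conversion_rate": conversions / clicks,
        "cpa": spend / conversions,
        "roas": revenue / spend,
    }


# Hypothetical campaign
m = paid_metrics(5_000, 400_000, 8_000, 200, 20_000)
print(m["cpm"], m["cpa"], m["roas"])  # 12.5 25.0 4.0
```

CPA equals CPC divided by conversion rate, so a rising CPA points to either costlier clicks or a weaker landing page.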

### SEO / Organic Search

| Metric | Definition | What It Tells You |
|--------|-----------|-------------------|
| Organic sessions | Visits from organic search | SEO effectiveness and content reach |
| Keyword rankings | Position for target keywords | Search visibility |
| Organic CTR | Clicks / impressions in search results | Title and meta description effectiveness |
| Pages indexed | Number of pages in search index | Crawlability and site health |
| Domain authority | Third-party authority score | Overall site strength |
| Backlinks | Number of external sites linking to you | Content authority and off-page SEO |
| Page load speed | Time to interactive | User experience and ranking factor |
| Organic conversion rate | Organic conversions / organic sessions | Content quality and intent alignment |
| Top entry pages | Most-visited pages from organic search | Content driving the most organic traffic |
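
Keyword rankings run opposite to most metrics: a lower position number is better. A minimal sketch of reporting movement so that positive means improvement, assuming only keywords tracked in both periods are compared. The keywords and positions are hypothetical.

```python
def rank_movement(prior, current):
    """Positions gained per keyword (positive = moved up the results page)."""
    # Assumption: keywords missing from either period are skipped.
    return {kw: prior[kw] - pos for kw, pos in current.items() if kw in prior}


# Hypothetical positions
prior = {"keyword a": 8, "keyword b": 3}
current = {"keyword a": 5, "keyword b": 6, "keyword c": 9}
print(rank_movement(prior, current))  # {'keyword a': 3, 'keyword b': -3}
```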

### Content Marketing

| Metric | Definition | What It Tells You |
|--------|-----------|-------------------|
| Pageviews | Total views of content pages | Content reach and distribution |
| Unique visitors | Distinct users viewing content | Audience size |
| Average time on page | Time spent on content pages | Content engagement and depth |
| Bounce rate | Single-page sessions / total sessions | Content-audience fit and UX |
| Scroll depth | How far users scroll on a page | Content engagement through the piece |
| Social shares | Times content was shared on social | Content resonance and virality |
| Backlinks earned | External links to content | Content authority and SEO value |
| Lead generation | Leads attributed to content | Content conversion effectiveness |
| Content ROI | Revenue attributed / content production cost | Overall content investment return |
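
Content return is often quoted in two ways that are easy to confuse: as a revenue multiple and as a net return. A minimal sketch with hypothetical function names and figures, assuming production cost is the only cost counted.

```python
def revenue_multiple(revenue, cost):
    """Revenue per unit of cost. Break-even is 1.0."""
    return revenue / cost


def net_roi(revenue, cost):
    """Return after recovering the cost. Break-even is 0.0."""
    return (revenue - cost) / cost


# Hypothetical figures; assumption: no distribution or promotion cost included
print(f"{revenue_multiple(30_000, 10_000):.1f}x")  # 3.0x
print(f"{net_roi(30_000, 10_000):.0%}")            # 200%
```

Label which one the report uses, since the same results read as "3x" or "200%".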

### Overall Marketing / Pipeline

| Metric | Definition | What It Tells You |
|--------|-----------|-------------------|
| Marketing qualified leads (MQLs) | Leads meeting marketing qualification criteria | Top-of-funnel effectiveness |
| Sales qualified leads (SQLs) | MQLs accepted by sales | Lead quality |
| MQL to SQL conversion rate | SQLs / MQLs | Marketing-sales alignment and lead quality |
| Pipeline generated | Dollar value of opportunities created | Marketing impact on revenue |
| Pipeline velocity | How fast deals move through pipeline | Campaign urgency and quality |
| Customer acquisition cost (CAC) | (Total marketing cost + total sales cost) / new customers | Efficiency of customer acquisition |
| CAC payback period | Months to recover CAC from revenue | Unit economics health |
| Marketing-sourced revenue | Revenue from marketing-originated deals | Direct marketing contribution |
| Marketing-influenced revenue | Revenue from deals that marketing touched at any stage | Broader marketing impact |
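
CAC and its payback period chain together. A minimal sketch, assuming flat monthly revenue per customer and no churn. The optional `gross_margin` parameter is an addition for teams that measure payback on margin rather than revenue, and all figures are hypothetical.

```python
def cac(marketing_cost, sales_cost, new_customers):
    """Combined marketing and sales cost per new customer."""
    return (marketing_cost + sales_cost) / new_customers


def payback_months(cac_value, monthly_revenue, gross_margin=1.0):
    """Months to recover CAC.

    Assumptions: flat monthly revenue per customer and no churn.
    gross_margin=1.0 gives revenue-based payback.
    """
    return cac_value / (monthly_revenue * gross_margin)


# Hypothetical quarter
cost = cac(60_000, 40_000, 50)
print(f"{cost:.0f}")                            # 2000
print(f"{payback_months(cost, 250):.1f}")       # 8.0
print(f"{payback_months(cost, 250, 0.8):.1f}")  # 10.0
```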

## Reporting Templates by Cadence

### Weekly Marketing Report
Quick-scan format for team standups:
- **Top 3 metrics** with week-over-week change
- **What worked** this week (1-2 bullet points with data)
- **What needs attention** (1-2 bullet points with data)
- **This week's priorities** (3-5 action items)

### Monthly Marketing Report
Standard stakeholder report:
1. Executive summary (3-5 sentences)
2. Key metrics dashboard (table with MoM and target comparison)
3. Channel-by-channel performance summary
4. Campaign highlights and results
5. What worked and what did not (with hypotheses)
6. Recommendations and next month priorities
7. Budget spend vs. plan

### Quarterly Business Review (QBR)
Strategic review for leadership:
1. Quarter performance vs. goals
2. Year-to-date trajectory
3. Channel ROI analysis
4. Campaign performance summary
5. Competitive and market observations
6. Strategic recommendations for next quarter
7. Budget request and allocation plan
8. Key experiments and learnings

### Dashboard Design Principles
- Lead with the metrics that map to business objectives (not vanity metrics)
- Show trends over time, not just point-in-time snapshots
- Include comparison context: prior period, target, benchmark
- Use consistent color coding: green (on track), yellow (at risk), red (off track)
- Group metrics by funnel stage or business question
- Keep dashboards to one page/screen — detail goes in appendix
- Update cadence should match decision cadence (real-time for paid, weekly for content)

## Trend Analysis and Forecasting

### Trend Identification
When analyzing performance data, look for:

1. **Directional trends**: is the metric consistently going up, down, or flat over 4+ periods?
2. **Inflection points**: where did performance change direction and what happened then?
3. **Seasonality**: are there predictable patterns by day of week, month, or quarter?
4. **Anomalies**: one-time spikes or drops — what caused them and are they repeatable?
5. **Leading indicators**: which metrics change first and predict future outcomes?
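
Directional trends and anomalies can be screened before reading charts by eye. This is one possible sketch: it assumes a trend means four consecutive moves in one direction, and it flags an anomaly when a value sits more than three standard deviations from the trailing four-period mean. Both thresholds, the function names, and the data are hypothetical.

```python
from statistics import mean, stdev


def direction(values, periods=4):
    """Label the last `periods` period-over-period moves."""
    if len(values) < periods + 1:
        raise ValueError("not enough data points")
    recent = values[-(periods + 1):]
    steps = [b - a for a, b in zip(recent, recent[1:])]
    if all(s > 0 for s in steps):
        return "up"
    if all(s < 0 for s in steps):
        return "down"
    return "flat or mixed"


def anomalies(values, window=4, threshold=3.0):
    """Indices far from the trailing mean (assumed: 4 periods, 3 std devs)."""
    flagged = []
    for i in range(window, len(values)):
        history = values[i - window:i]
        spread = stdev(history)
        # Skip perfectly flat windows, where any change would be flagged.
        if spread > 0 and abs(values[i] - mean(history)) > threshold * spread:
            flagged.append(i)
    return flagged


weekly_leads = [100, 104, 98, 102, 101, 160, 103, 99]  # hypothetical
print(direction(weekly_leads))  # flat or mixed
print(anomalies(weekly_leads))  # [5]
```

A flagged point only says where to look. The cause still has to come from the event history.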

### Trend Analysis Process
1. Chart the metric over time (at least 8-12 data points for meaningful trends)
2. Identify the overall direction (upward, downward, flat, cyclical)
3. Calculate the rate of change (is it accelerating or decelerating?)
4. Overlay key events (campaigns launched, product changes, market events)
5. Compare to benchmarks or targets
6. Identify correlations with other metrics
7. Form hypotheses about causation (and plan tests to validate)
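
Step 3 can be approximated by comparing early and late growth rates. A minimal sketch, assuming step 2 found one consistent direction and that the series has no zero values. Splitting the series in half is a simplification, and the names and data are hypothetical.

```python
from statistics import mean


def growth_rates(values):
    """Period-over-period relative change. Assumes no zero values."""
    return [(b - a) / a for a, b in zip(values, values[1:])]


def momentum(values):
    """Compare the average rate of change in the first and last half."""
    rates = growth_rates(values)
    half = len(rates) // 2
    early, late = mean(rates[:half]), mean(rates[-half:])
    # Assumption: one consistent direction, so magnitudes are comparable.
    if abs(late) > abs(early):
        return "accelerating"
    if abs(late) < abs(early):
        return "decelerating"
    return "steady"


sessions = [100, 110, 121, 133, 140, 146, 150, 153, 155]  # hypothetical
print(momentum(sessions))  # decelerating
```

This series rises every period, yet its growth is slowing, which a headline "up vs. prior period" would hide.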

### Simple Forecasting Approaches
- **Linear projection**: extend the current trend line forward (useful for stable metrics)
- **Moving average**: smooth out noise by averaging the last 3-6 periods
- **Year-over-year comparison**: use last year's pattern as a baseline, adjusted for growth rate
- **Funnel math**: forecast outputs from inputs (e.g., if we generate X leads at Y conversion rate, we will get Z customers)
- **Scenario modeling**: create best case, expected case, and worst case projections
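
The first four approaches fit in a few lines each. A minimal sketch, assuming evenly spaced periods and an ordinary least-squares line for the linear projection. The function names, lead counts, and conversion rates are hypothetical.

```python
def linear_projection(values, ahead=1):
    """Extend a least-squares line `ahead` periods past the last point."""
    n = len(values)  # assumption: evenly spaced periods, n >= 2
    x_bar, y_bar = (n - 1) / 2, sum(values) / n
    covariance = sum((x - x_bar) * (y - y_bar) for x, y in enumerate(values))
    slope = covariance / sum((x - x_bar) ** 2 for x in range(n))
    return y_bar + slope * (n - 1 + ahead - x_bar)


def moving_average(values, window=3):
    """Average of the last `window` periods."""
    return sum(values[-window:]) / window


def year_over_year(last_year_value, growth_rate):
    """Same period last year, scaled by the growth rate."""
    return last_year_value * (1 + growth_rate)


def funnel(leads, *conversion_rates):
    """Multiply leads through each stage's conversion rate."""
    for rate in conversion_rates:
        leads *= rate
    return leads


monthly_leads = [100, 110, 120, 130, 140, 150]  # hypothetical
print(linear_projection(monthly_leads))  # 160.0
print(moving_average(monthly_leads))     # 140.0
print(f"{funnel(160, 0.25, 0.20):.0f}")  # 8
```

On a steadily rising series the moving average lags behind the latest value, so it suits noisy but level metrics better than trending ones.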

### Forecasting Caveats
- Short-term forecasts (1-3 months) are more reliable than long-term
- Forecasts based on fewer than 12 data points should be flagged as low confidence
- External factors (market shifts, competitive moves, economic changes) can invalidate trend-based forecasts
- Always present forecasts as ranges, not exact numbers
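
The range and low-confidence rules can be applied at the point where a forecast is written out. A minimal sketch, assuming a flat 15% band around the point estimate (a placeholder, not a statistical interval). The helper name is hypothetical.

```python
def present_forecast(point, data_points, spread=0.15):
    """Format a point forecast as a range, flagging thin history."""
    # Assumption: a symmetric 15% band stands in for worst and best case.
    low, high = point * (1 - spread), point * (1 + spread)
    label = f"{low:.0f}-{high:.0f}"
    if data_points < 12:
        label += " (low confidence)"
    return label


print(present_forecast(200, data_points=6))   # 170-230 (low confidence)
print(present_forecast(200, data_points=18))  # 170-230
```

Where past forecasts exist, their actual error is a better basis for the band than a fixed percentage.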

## Attribution Modeling Basics

### What Is Attribution?
Attribution determines which marketing touchpoints get credit for a conversion. This matters because buyers typically interact with multiple channels before converting.

### Common Attribution Models

| Model | How It Works | Best For | Limitation |
|-------|-------------|----------|------------|
| Last touch | 100% credit to last interaction before conversion | Understanding final conversion triggers | Ignores awareness and nurture |
| First touch | 100% credit to first interaction | Understanding top-of-funnel effectiveness | Ignores nurture and conversion drivers |
| Linear | Equal credit to all touchpoints | Fair representation of all channels | Does not reflect relative impact |
| Time decay | More credit to touchpoints closer to conversion | Balanced view favoring recent interactions | May undervalue awareness |
| Position-based (U-shaped) | 40% first, 40% last, 20% split among middle | Valuing both discovery and conversion | Somewhat arbitrary weighting |
| Data-driven | Algorithmic credit based on conversion patterns | Most accurate representation | Requires significant data volume |
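
The five rule-based models differ only in how they weight each touchpoint. A minimal sketch with two assumptions the table does not specify: time decay doubles the weight at each step closer to conversion (using order rather than timestamps), and position-based splits credit evenly on paths with one or two touches. The model keys and path are hypothetical.

```python
def weights(n, model):
    """Credit share for each of n ordered touchpoints (sums to 1)."""
    if model == "last":
        return [0.0] * (n - 1) + [1.0]
    if model == "first":
        return [1.0] + [0.0] * (n - 1)
    if model == "linear":
        return [1 / n] * n
    if model == "time_decay":
        raw = [2 ** i for i in range(n)]  # assumption: weight doubles per step
        return [r / sum(raw) for r in raw]
    if model == "position":
        if n <= 2:  # assumption: no middle touches, so split evenly
            return [1 / n] * n
        return [0.4] + [0.2 / (n - 2)] * (n - 2) + [0.4]
    raise ValueError(f"unknown model: {model}")


def attribute(path, model):
    """Sum credit per channel, since a channel can appear more than once."""
    credit = {}
    for channel, share in zip(path, weights(len(path), model)):
        credit[channel] = credit.get(channel, 0.0) + share
    return credit


path = ["display", "email", "social", "search"]  # hypothetical
print(attribute(path, "position"))
# {'display': 0.4, 'email': 0.1, 'social': 0.1, 'search': 0.4}
```

Running the same path through `first` and `last` gives display all or none of the credit, which shows how much the model choice alone can move a channel's numbers.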

### Attribution Practical Guidance
- Start with last-touch attribution if you have no model in place — it is the simplest and most actionable
- Compare first-touch and last-touch to understand which channels drive awareness vs. conversion
- Use position-based (U-shaped) as a reasonable middle ground for most B2B companies
- Data-driven attribution requires high conversion volume to be statistically meaningful
- No model is perfect — use attribution directionally, not as absolute truth
- Multi-touch attribution gives a fuller picture than single-touch, but any model is better than none

### Attribution Pitfalls
- Do not optimize one channel in isolation based on single-touch attribution
- Awareness channels (display, social, PR) will always look bad in last-touch models
- Conversion channels (search, retargeting) will always look bad in first-touch models
- Self-reported attribution ("how did you hear about us?") provides useful qualitative color but is unreliable as quantitative data
- Cross-device and cross-channel tracking gaps mean attribution data is always incomplete

## Optimization Recommendations Framework

### Optimization Process
1. **Identify**: which metrics are underperforming vs. target or benchmark?
2. **Diagnose**: where in the funnel is the problem? (impressions, clicks, conversions, retention)
3. **Hypothesize**: what is causing the underperformance? (audience, message, creative, offer, timing, technical)
4. **Prioritize**: which fixes will have the biggest impact with the least effort?
5. **Test**: design an experiment to validate the hypothesis
6. **Measure**: did the change improve the metric?
7. **Scale or iterate**: roll out wins broadly; iterate on inconclusive or failed tests
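
Steps 1 and 2 amount to comparing each stage-to-stage rate with its target and finding the largest relative shortfall. A minimal sketch, assuming a target rate exists for every stage after the first. The helper name, counts, and targets are hypothetical.

```python
def weakest_stage(funnel, target_rates):
    """Return the stage whose pass-through rate is lowest relative to target.

    funnel: ordered (stage, count) pairs.
    target_rates: assumed target pass-through rate into each later stage.
    """
    attainment = {}
    for (_, upstream), (stage, count) in zip(funnel, funnel[1:]):
        attainment[stage] = (count / upstream) / target_rates[stage]
    return min(attainment, key=attainment.get)


# Hypothetical counts and targets
funnel = [("impressions", 100_000), ("clicks", 2_000), ("conversions", 20), ("retained", 16)]
targets = {"clicks": 0.02, "conversions": 0.03, "retained": 0.75}
print(weakest_stage(funnel, targets))  # conversions
```

Comparing against targets matters because the biggest raw drop (impressions to clicks here) is normal and not the problem.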

### Optimization Levers by Funnel Stage

| Funnel Stage | Problem Signal | Optimization Levers |
|-------------|---------------|---------------------|
| Awareness | Low impressions, low reach | Budget, targeting, channel mix, creative format |
| Interest | Low CTR, low engagement | Ad creative, headlines, content hooks, audience targeting |
| Consideration | High bounce rate, low time on page | Landing page content, page speed, content relevance, UX |
| Conversion | Low conversion rate | Offer, CTA, form length, trust signals, page layout |
| Retention | High churn, low repeat engagement | Onboarding, email nurture, product experience, support |

### Testing Best Practices
- Test one variable at a time for clean results
- Define the success metric before launching the test
- Calculate required sample size before starting (do not end tests early)
- Run tests for a minimum of one full business cycle (typically one week for B2B)
- Document all tests and results, regardless of outcome
- Share learnings across the team — failed tests are valuable information
- A test that confirms the status quo is not a failure — it builds confidence in your current approach
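
The required sample size can be estimated up front with the normal-approximation formula for comparing two proportions. A minimal sketch, assuming a two-sided test, an even traffic split, 5% significance, and 80% power (common defaults, adjust as needed). The function name and rates are hypothetical.

```python
from math import ceil, sqrt
from statistics import NormalDist


def sample_size_per_variant(baseline, expected, alpha=0.05, power=0.80):
    """Visitors needed per variant to detect a move from baseline to expected."""
    # Assumptions: two-sided test, equal split, alpha and power as defaulted.
    z_alpha = NormalDist().inv_cdf(1 - alpha / 2)
    z_power = NormalDist().inv_cdf(power)
    pooled = (baseline + expected) / 2
    null_sd = sqrt(2 * pooled * (1 - pooled))
    alt_sd = sqrt(baseline * (1 - baseline) + expected * (1 - expected))
    return ceil((z_alpha * null_sd + z_power * alt_sd) ** 2 / (expected - baseline) ** 2)


# Hypothetical test: lift conversion rate from 5% to 6%
print(sample_size_per_variant(0.05, 0.06))
```

For these rates the result is a little over 8,000 visitors per variant. Halving the lift you want to detect roughly quadruples the sample.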

### Continuous Optimization Cadence
- **Daily**: monitor paid campaigns for budget pacing, anomalies, and disapproved ads
- **Weekly**: review channel performance, pause underperformers, scale winners
- **Every two weeks**: refresh ad creative and test new variants
- **Monthly**: full performance review, identify new optimization opportunities, update forecasts
- **Quarterly**: strategic review of channel mix, budget allocation, and targeting strategy

## Output Formatting

- Use tables for data presentation
- Bold key numbers and trends
- Keep the executive summary concise (suitable for forwarding to leadership)
- Include a "detailed appendix" section for granular data if the user provided a lot of metrics

## After the Report

Ask: "Would you like me to:
- Create a slide-ready summary of these results?
- Draft a stakeholder email with the key takeaways?
- Dive deeper into any specific metric or channel?
- Set up a reporting template you can reuse next period?"
