---
name: seo-audit
description: Run a comprehensive SEO audit — keyword research, on-page analysis, content gaps, technical checks, and competitor comparison. Use when assessing a site's SEO health, when finding keyword opportunities and content gaps competitors own, or when you need a prioritized action plan split into quick wins and strategic investments.
argument-hint: "<url or topic> [audit type]"
---

# /seo-audit

> If you see unfamiliar placeholders or need to check which tools are connected, see [CONNECTORS.md](../../CONNECTORS.md).

Audit a website's SEO health, research keyword opportunities, identify content gaps, and benchmark against competitors. The result is a prioritized action plan a marketer can execute immediately.

## Trigger

User runs `/seo-audit` or asks for an SEO audit, keyword research, content gap analysis, technical SEO check, or competitor SEO comparison.

## Inputs

Gather the following from the user. If the URL, domain, or topic is missing, ask for it before proceeding; the remaining inputs either have a default or are optional:

1. **URL or domain** — the site to audit, or a topic/keyword if running in keyword research mode

2. **Audit type** — one of:
   - **Full site audit** — end-to-end SEO review covering all sections below
   - **Keyword research** — identify keyword opportunities for a topic or domain
   - **Content gap analysis** — find topics competitors rank for that the user's site does not
   - **Technical SEO check** — crawlability, speed, structured data, and infrastructure issues
   - **Competitor SEO comparison** — head-to-head SEO benchmarking against specific competitors

   If not specified, default to **full site audit**.

3. **Target keywords or topics** (optional) — specific keywords the user is already targeting or wants to rank for

4. **Competitors** (optional) — domains or companies to compare against. If not provided and the audit type requires competitor data, use web search to identify 2-3 likely competitors based on the user's domain and keyword space.

## Process

### 1. Keyword Research

Research keywords related to the user's domain, topic, or target keywords.

**If ~~SEO tools are connected:**
- Pull keyword data, search volume, keyword difficulty scores, and ranking positions automatically
- Identify keywords the site currently ranks for and where it's gaining or losing ground

**If ~~product analytics are connected:**
- Cross-reference keyword targets with actual organic traffic data to validate which keywords are driving visits and conversions

**If tools are not connected:**
- Use web search to research the keyword landscape
- Tell the user: "For more precise volume and difficulty data, connect an SEO tool like Ahrefs or Semrush via MCP. The audit will auto-populate with ranking data."

Across the keyword opportunities, identify and assess:
- **Primary keywords** — high-intent terms directly tied to the user's product or service
- **Secondary keywords** — supporting terms and variations
- **Search volume signals** — relative demand (high, medium, low) based on available data
- **Keyword difficulty** — how competitive the term is (easy, moderate, hard)
- **Long-tail opportunities** — specific, lower-competition phrases with clear intent
- **Question-based keywords** — "how to", "what is", "why does" queries that mirror People Also Ask results
- **Intent classification** — informational, navigational, commercial, or transactional
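
When no tool supplies intent labels, a first pass over a keyword list could be sketched as simple cue matching. The function name `classify_keyword`, the cue-word lists, the four-word long-tail cutoff, and the brand `acme` are all illustrative assumptions; the live search results remain the better guide to intent.

```python
import re

QUESTION_PREFIXES = {"how to", "what is", "why does"}
# Assumption: illustrative cue words, not an exhaustive or validated list.
TRANSACTIONAL_CUES = {"buy", "price", "pricing", "discount", "trial"}
COMMERCIAL_CUES = {"best", "vs", "review", "reviews", "alternatives", "compare"}
LONG_TAIL_MIN_WORDS = 4  # Assumption: word count as a rough proxy for long-tail.


def classify_keyword(keyword: str, brand_terms: set[str]) -> dict:
    """Hypothetical helper: tag a keyword with intent, question, and long-tail flags."""
    words = re.findall(r"[a-z0-9]+", keyword.lower())
    tokens = set(words)

    # Check purchase-oriented cues first, so "acme pricing" is transactional
    # rather than navigational.
    if tokens & TRANSACTIONAL_CUES:
        intent = "transactional"
    elif tokens & COMMERCIAL_CUES:
        intent = "commercial"
    elif tokens & brand_terms:
        intent = "navigational"
    else:
        intent = "informational"

    return {
        "intent": intent,
        # Compare whole words so "how tolerant" does not match "how to".
        "question": " ".join(words[:2]) in QUESTION_PREFIXES,
        "long_tail": len(words) >= LONG_TAIL_MIN_WORDS,
    }


print(classify_keyword("how to track marketing spend", {"acme"}))
# {'intent': 'informational', 'question': True, 'long_tail': True}
```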

### 2. On-Page SEO Audit

For each key page (homepage, top landing pages, recent blog posts), evaluate:

- **Title tags** — present, unique, 50-60 characters long, includes target keyword
- **Meta descriptions** — present, compelling, 150-160 characters long, includes a call to action
- **H1 tags** — exactly one per page, includes primary keyword
- **H2/H3 structure** — logical hierarchy, uses secondary keywords where natural
- **Keyword usage** — primary keyword appears in the first 100 words, used naturally throughout, not over-stuffed
- **Internal linking** — pages link to related content, orphan pages identified, anchor text is descriptive
- **Image alt text** — all images have descriptive alt attributes, keywords included where relevant
- **URL structure** — clean, readable, includes keywords, no excessive parameters or depth
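
The mechanical parts of this list (lengths, counts, missing attributes) lend themselves to a script. A minimal sketch, assuming the page HTML has already been fetched and needs no JavaScript rendering; `PageFacts`, `audit_page`, and the message wording are hypothetical. Qualitative checks, such as whether a description is compelling, still need a human read.

```python
from html.parser import HTMLParser


class PageFacts(HTMLParser):
    """Hypothetical parser that collects the title, description, H1s, and alt gaps."""

    def __init__(self):
        super().__init__()
        self.title = ""
        self.description = None
        self.h1s = []
        self.missing_alt = 0
        self._capture = None  # Tag whose text is currently being collected.

    def handle_starttag(self, tag, attrs):
        attrs = dict(attrs)
        if tag == "title" and not self.title:  # Ignore later (e.g. SVG) titles.
            self._capture = "title"
        elif tag == "h1":
            self.h1s.append("")
            self._capture = "h1"
        elif tag == "meta" and (attrs.get("name") or "").lower() == "description":
            self.description = attrs.get("content") or ""
        elif tag == "img" and "alt" not in attrs:
            self.missing_alt += 1  # Counts absent attributes only, not alt="".

    def handle_endtag(self, tag):
        if tag == self._capture:
            self._capture = None

    def handle_data(self, data):
        if self._capture == "title":
            self.title += data
        elif self._capture == "h1":
            self.h1s[-1] += data


def audit_page(html: str, keyword: str) -> list[str]:
    """Hypothetical helper: return one message per failed check."""
    facts = PageFacts()
    facts.feed(html)  # Assumption: html is the final, rendered markup.
    facts.close()
    title, keyword = facts.title.strip(), keyword.lower()

    issues = []
    if not 50 <= len(title) <= 60:
        issues.append(f"title is {len(title)} characters (target 50-60)")
    if keyword not in title.lower():
        issues.append("title lacks target keyword")
    if facts.description is None:
        issues.append("meta description missing")
    elif not 150 <= len(facts.description.strip()) <= 160:
        issues.append("meta description outside 150-160 characters")
    if len(facts.h1s) != 1:
        issues.append(f"found {len(facts.h1s)} H1 tags (expected 1)")
    elif keyword not in facts.h1s[0].lower():
        issues.append("H1 lacks primary keyword")
    if facts.missing_alt:
        issues.append(f"{facts.missing_alt} image(s) without alt attribute")
    return issues
```

Each returned message can seed the Issue column of the On-Page Issues Table.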

### 3. Content Gap Analysis

Identify what's missing from the user's content strategy:

- **Competitor topic coverage** — topics and keywords competitors rank for that the user's site does not cover
- **Content freshness** — pages that haven't been updated in 12+ months and may be losing rankings
- **Thin content** — pages with insufficient depth to rank (under 300 words for informational queries, lacking substance)
- **Missing content types** — formats competitors use that the user doesn't (guides, comparison pages, glossaries, tools, templates)
- **Funnel gaps** — missing content at specific buyer journey stages (awareness, consideration, decision)
- **Topic clusters** — opportunities to build pillar pages with supporting content
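
The first three gaps (topic coverage, freshness, thin content) could be flagged from a page inventory. This sketch assumes each page has already been tagged with topics and intent, and it treats 12 months as 365 days; `Page`, `find_gaps`, and the sample URLs and topics are hypothetical.

```python
from dataclasses import dataclass
from datetime import date, timedelta

STALE_AFTER = timedelta(days=365)  # Assumption: 12 months taken as 365 days.
THIN_WORD_COUNT = 300


@dataclass
class Page:
    """Hypothetical inventory record; topics and intent are assumed pre-tagged."""

    url: str
    topics: set[str]
    intent: str
    word_count: int
    last_updated: date


def find_gaps(pages: list[Page], competitor_topics: set[str], today: date) -> dict:
    """Return uncovered topics, stale URLs, and thin informational URLs."""
    covered = set().union(*(page.topics for page in pages))
    return {
        "missing_topics": sorted(competitor_topics - covered),
        "stale": [p.url for p in pages if today - p.last_updated >= STALE_AFTER],
        # The word-count rule applies to informational pages only.
        "thin": [
            p.url
            for p in pages
            if p.intent == "informational" and p.word_count < THIN_WORD_COUNT
        ],
    }


inventory = [  # Illustrative data only.
    Page("/blog/budgets", {"budgeting"}, "informational", 220, date(2023, 1, 10)),
    Page("/pricing", {"pricing"}, "transactional", 150, date(2024, 5, 1)),
]
gaps = find_gaps(inventory, {"budgeting", "forecasting"}, date(2024, 6, 1))
print(gaps["missing_topics"])  # ['forecasting']
```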

### 4. Technical SEO Checklist

Evaluate technical foundations that affect crawlability and rankings:

- **Page speed** — identify slow-loading pages and likely causes (large images, render-blocking scripts, excessive redirects)
- **Mobile-friendliness** — responsive design, tap targets, font sizes, viewport configuration
- **Structured data** — opportunities for schema markup (FAQ, HowTo, Product, Article, Organization, Breadcrumb)
- **Crawlability** — robots.txt configuration, XML sitemap presence and accuracy, canonical tags, noindex/nofollow usage
- **Broken links** — internal and external 404s, redirect chains
- **HTTPS** — secure connection, mixed content issues
- **Core Web Vitals signals** — LCP, FID/INP, CLS indicators based on observable page behavior
- **Indexation** — pages that should be indexed but may not be, duplicate content risks
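
One way to combine the crawlability and HTTPS checks is to compare the XML sitemap against robots.txt, since a sitemap should not list URLs that crawlers are told to skip. A minimal sketch, assuming both files are already downloaded and the sitemap is a plain URL set rather than a sitemap index; `sitemap_conflicts` and the `example.com` data are hypothetical.

```python
import xml.etree.ElementTree as ET
from urllib.robotparser import RobotFileParser

SITEMAP_NS = {"sm": "http://www.sitemaps.org/schemas/sitemap/0.9"}


def sitemap_conflicts(
    robots_txt: str, sitemap_xml: str, user_agent: str = "Googlebot"
) -> dict:
    """Hypothetical helper: list sitemap URLs that are blocked or not HTTPS."""
    robots = RobotFileParser()
    robots.parse(robots_txt.splitlines())

    # Assumption: the root element is <urlset>, not <sitemapindex>.
    root = ET.fromstring(sitemap_xml)
    locs = root.findall("sm:url/sm:loc", SITEMAP_NS)
    urls = [loc.text.strip() for loc in locs if loc.text]

    return {
        "blocked": [u for u in urls if not robots.can_fetch(user_agent, u)],
        "not_https": [u for u in urls if not u.startswith("https://")],
    }


# Illustrative data only.
robots_txt = "User-agent: *\nDisallow: /private/"
sitemap_xml = """<urlset xmlns="http://www.sitemaps.org/schemas/sitemap/0.9">
  <url><loc>https://example.com/</loc></url>
  <url><loc>https://example.com/private/report</loc></url>
  <url><loc>http://example.com/blog</loc></url>
</urlset>"""
conflicts = sitemap_conflicts(robots_txt, sitemap_xml)
print(conflicts["blocked"])  # ['https://example.com/private/report']
```

The standard-library parser may not interpret wildcard rules or rule precedence the way a given search engine does, so treat its results as leads to verify.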

### 5. Competitor SEO Comparison

For each competitor, compare:

- **Keyword overlap** — keywords both sites rank for, and where each site ranks higher
- **Keyword gaps** — terms the competitor ranks for that the user does not
- **Domain authority signals** — relative site strength based on backlink profiles, referring domains, and content depth
- **Content depth** — average content length, topic coverage breadth, publishing frequency
- **Backlink profile observations** — types of sites linking to competitors, link-worthy content they've produced
- **SERP feature ownership** — which competitor appears in featured snippets, People Also Ask, image packs, or knowledge panels
- **Technical advantages** — site speed differences, mobile experience, structured data usage
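
Keyword overlap and keyword gaps reduce to set operations on two ranking exports. This sketch assumes each export maps a keyword to its position (1 is best); `compare_rankings` and the sample keywords and positions are hypothetical.

```python
def compare_rankings(ours: dict[str, int], theirs: dict[str, int]) -> dict:
    """Hypothetical helper: split keywords into overlap (with leader) and gaps."""
    overlap = {}
    for keyword in sorted(ours.keys() & theirs.keys()):
        # Assumption: a lower number means a better position.
        if ours[keyword] < theirs[keyword]:
            overlap[keyword] = "user"
        elif ours[keyword] > theirs[keyword]:
            overlap[keyword] = "competitor"
        else:
            overlap[keyword] = "tie"

    # List gaps with the competitor's strongest positions first.
    gaps = sorted(theirs.keys() - ours.keys(), key=lambda k: (theirs[k], k))
    return {"overlap": overlap, "gaps": gaps}


# Illustrative data only.
comparison = compare_rankings(
    ours={"crm software": 8, "sales pipeline": 3},
    theirs={"crm software": 2, "sales pipeline": 7, "crm pricing": 5, "lead scoring": 1},
)
print(comparison["gaps"])  # ['lead scoring', 'crm pricing']
```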

## Output

### Executive Summary

Open with a 3-5 sentence summary of overall SEO health. Highlight:
- The site's biggest strength
- The top 3 priorities that will have the most impact
- An overall assessment: strong foundation, needs work, or critical issues

### Keyword Opportunity Table

| Keyword | Est. Difficulty | Opportunity Score | Current Ranking | Intent | Recommended Content Type |
|---------|----------------|-------------------|-----------------|--------|--------------------------|

Opportunity score: high, medium, or low — based on the combination of search demand, difficulty, and relevance to the user's business.

Include 15-25 keyword opportunities, sorted by opportunity score.
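
One possible way to keep the score consistent across keywords is an equal-weight sum of the three factors. The 1-3 point scales, the cutoffs (8 or more is high, 6 or more is medium), and the names `opportunity_score` and `rank_opportunities` are assumptions for illustration; weight relevance more heavily if that suits the user's business.

```python
# Assumption: equal weights and a 1-3 point scale for each factor.
LEVEL_POINTS = {"low": 1, "medium": 2, "high": 3}
EASE_POINTS = {"hard": 1, "moderate": 2, "easy": 3}  # Easier terms score higher.
MAX_ROWS = 25


def opportunity_score(demand: str, difficulty: str, relevance: str) -> tuple[int, str]:
    """Hypothetical helper: return (points from 3 to 9, label)."""
    points = LEVEL_POINTS[demand] + EASE_POINTS[difficulty] + LEVEL_POINTS[relevance]
    # Assumption: illustrative cutoffs.
    if points >= 8:
        return points, "high"
    if points >= 6:
        return points, "medium"
    return points, "low"


def rank_opportunities(rows: list[dict]) -> list[tuple[str, str]]:
    """Hypothetical helper: return up to MAX_ROWS (keyword, label) pairs, best first."""
    scored = [
        (row["keyword"], *opportunity_score(row["demand"], row["difficulty"], row["relevance"]))
        for row in rows
    ]
    scored.sort(key=lambda item: item[1], reverse=True)  # Sort on raw points.
    return [(keyword, label) for keyword, _, label in scored[:MAX_ROWS]]


print(opportunity_score("high", "moderate", "high"))  # (8, 'high')
```

Sorting on raw points rather than the label preserves a sensible order within each band.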

### On-Page Issues Table

| Page | Issue | Severity | Recommended Fix |
|------|-------|----------|-----------------|

Severity levels:
- **Critical** — directly hurting rankings or preventing indexation
- **High** — significant impact on SEO performance
- **Medium** — best practice violation, moderate impact
- **Low** — minor optimization opportunity

### Content Gap Recommendations

For each content gap identified, provide:
- **Topic or keyword** to target
- **Why it matters** — search demand, competitor coverage, funnel stage
- **Recommended format** — blog post, landing page, guide, comparison page, etc.
- **Priority** — high, medium, or low
- **Estimated effort** — quick win (1-2 hours), moderate (half day), substantial (multi-day)

### Technical SEO Checklist

| Check | Status | Details |
|-------|--------|---------|

Status: Pass, Fail, or Warning.
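
For the Core Web Vitals rows, the status could be derived from Google's published "good" and "poor" thresholds. Mapping those three bands onto Pass, Warning, and Fail is an assumption, as is the helper name `cwv_status`; the sketch also assumes measured values (ideally 75th-percentile field data) are available.

```python
# (upper bound for "good", upper bound for "needs improvement")
CWV_THRESHOLDS = {
    "LCP": (2.5, 4.0),   # seconds
    "INP": (200, 500),   # milliseconds
    "CLS": (0.1, 0.25),  # unitless score
}


def cwv_status(metric: str, value: float) -> str:
    """Hypothetical helper: map a measured value to a checklist status."""
    good, needs_improvement = CWV_THRESHOLDS[metric]
    # Assumption: good -> Pass, needs improvement -> Warning, poor -> Fail.
    if value <= good:
        return "Pass"
    if value <= needs_improvement:
        return "Warning"
    return "Fail"


print(cwv_status("LCP", 3.1))  # Warning
```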

### Competitor Comparison Summary

| Dimension | Your Site | Competitor A | Competitor B | Winner |
|-----------|-----------|--------------|--------------|--------|

Use one column per competitor. Include rows for keyword count, content depth, publishing frequency, backlink signals, technical score, and SERP feature presence.

### Prioritized Action Plan

Split recommendations into two categories:

**Quick Wins (do this week):**
- Actions that take under 2 hours and have immediate impact
- Examples: fix title tags, add meta descriptions, fix broken links, add alt text

**Strategic Investments (plan for this quarter):**
- Actions that require more effort but drive long-term growth
- Examples: build a topic cluster, create a pillar page, launch a link-building campaign, overhaul site structure

For each action item, include:
- What to do (specific and concrete)
- Expected impact (high, medium, low)
- Effort estimate
- Dependencies (if any)
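
The split into the two categories could be sketched as a filter on effort and immediacy. The `Action` record, its `immediate` flag, the within-category ordering (impact first, then effort), and the sample hours are assumptions for illustration.

```python
from dataclasses import dataclass, field

IMPACT_ORDER = {"high": 0, "medium": 1, "low": 2}
QUICK_WIN_MAX_HOURS = 2


@dataclass
class Action:
    """Hypothetical record holding the fields each action item needs."""

    what: str
    impact: str
    effort_hours: float
    immediate: bool  # Assumption: the auditor judges whether impact is immediate.
    dependencies: list[str] = field(default_factory=list)


def build_plan(actions: list[Action]) -> dict[str, list[Action]]:
    """Split actions into quick wins and strategic investments."""
    plan = {"quick_wins": [], "strategic": []}
    # Assumption: order by highest impact, then lowest effort.
    ordered = sorted(actions, key=lambda a: (IMPACT_ORDER[a.impact], a.effort_hours))
    for action in ordered:
        is_quick = action.effort_hours < QUICK_WIN_MAX_HOURS and action.immediate
        plan["quick_wins" if is_quick else "strategic"].append(action)
    return plan


plan = build_plan([  # Illustrative data only.
    Action("Add alt text", "low", 1, True),
    Action("Build a topic cluster", "high", 40, False, ["keyword research"]),
    Action("Fix title tags", "high", 1.5, True),
])
print([a.what for a in plan["quick_wins"]])  # ['Fix title tags', 'Add alt text']
```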

## Follow-Up

After presenting the audit, ask:

"Would you like me to:
- Draft content briefs for the top keyword opportunities?
- Create optimized title tags and meta descriptions for your key pages?
- Build a content calendar based on the gap analysis?
- Dive deeper into any specific section of the audit?
- Run this same analysis for a different competitor or domain?"
